On demand

Agent Skills: Transform Claude from Assistant to Specialized Agent

Learn how to turn Claude from a conversational assistant into a specialized agent that executes complex, repeatable workflows tailored to your needs. Marius Buleandra from Anthropic's Applied AI team shares how Agent Skills can automate tasks that used to take hours, from customer prep work to enterprise document creation, and shows you how to build your own custom Skills.

In this technical deep dive, you'll explore the architecture behind Skills, see live demonstrations of both pre-built and custom Skills, and learn best practices for creating Skills that encode your organization's workflows and expertise.

Featured speakers

  • Marius Buleandra

    Applied AI team at Anthropic and former YC founder

What you’ll learn

  • Understand the Skills mental model – Learn how Skills transform Claude from a generalist into a specialist for your specific workflows, with access to your tools and processes

  • See real-world applications – Discover when to use Skills for specialized tasks, repeatable workflows, and complex multi-step processes, with live demos of document creation and custom workflow automation

  • Learn the technical architecture – Understand how Skills work under the hood, from Claude's virtual machine (VM) environment to Skill loading and execution patterns

  • Build your own custom Skills – Get hands-on guidance for creating Skills with the Skill Creator, the API, or Claude Code, including best practices for scope, examples, and composition

  • Automate your repetitive work – Transform tasks that take hours into 3-minute workflows by encoding your organization's expertise into reusable Skills
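
To make the ideas of building and loading a Skill more concrete, here is a minimal sketch, assuming a Skill is a folder containing a SKILL.md file whose header lists a name and a description, followed by instructions. It shows one plausible loading pattern: index only the short descriptions up front, then read the full instructions when a task calls for them. The customer-prep Skill, its steps, and the helper functions are hypothetical, and the header parser is a simplified stand-in for a real YAML parser. This illustrates the pattern rather than Claude's actual loader.

```python
import tempfile
from pathlib import Path

# Hypothetical Skill; the SKILL.md layout (header plus body) is an assumption.
SKILL_MD = """---
name: customer-prep
description: Builds a one-page briefing before a customer meeting.
---
1. Collect recent account notes.
2. Summarize open issues.
3. Draft three talking points.
"""


def split_skill(text):
    """Split SKILL.md text into (metadata dict, instruction body)."""
    _, header, body = text.split("---\n", 2)
    # Simplified parser: handles only flat "key: value" lines, not full YAML.
    meta = dict(line.split(": ", 1) for line in header.splitlines() if line.strip())
    return meta, body.strip()


def write_skill(root, folder, text):
    """Hypothetical helper: create root/folder/SKILL.md."""
    skill_dir = Path(root) / folder
    skill_dir.mkdir(parents=True, exist_ok=True)
    (skill_dir / "SKILL.md").write_text(text, encoding="utf-8")


def index_skills(root):
    """Hypothetical helper: keep only each Skill's description and file path."""
    index = {}
    for path in sorted(Path(root).glob("*/SKILL.md")):
        meta, _ = split_skill(path.read_text(encoding="utf-8"))
        index[meta["name"]] = {"description": meta["description"], "path": path}
    return index


def load_skill(index, name):
    """Hypothetical helper: read the full instructions for one chosen Skill."""
    _, body = split_skill(index[name]["path"].read_text(encoding="utf-8"))
    return body


# Usage: write one Skill, list its description, then load its instructions.
with tempfile.TemporaryDirectory() as tmp:
    write_skill(tmp, "customer-prep", SKILL_MD)
    skills = index_skills(tmp)
    print(skills["customer-prep"]["description"])
    print(load_skill(skills, "customer-prep"))
```

Under these assumptions, the index stays small even as Skills are added, and the description is all an agent has when choosing a Skill, so a narrowly scoped, specific description matters.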
