On demand

AI agents in the enterprise: Leadership lessons and demos from Box and Anthropic

Join us for a technical deep dive into AI agents with leaders from Anthropic and Box. You’ll get practical leadership lessons on how to build and scale sophisticated AI agents. Learn about the latest innovations with Sonnet 3.7 in action, and how Box is reimagining their roadmap to focus on enterprise AI agents. You'll also see live demonstrations including an exclusive first look at Anthropic’s first agent product in research preview (Claude Code).

Featured speakers

  • Michael Gerstenhaber

    Head of Product Management at Anthropic

  • Barry Zhang

    Member of Technical Staff at Anthropic

  • Ben Kus

    CTO at Box

What you’ll learn

This session combines practical leadership lessons with hands-on demos to show you how to drive real-world impact with AI agents. Topics include:

  • The evolution of AI agents and their business impact

  • Real-world implementation strategies and lessons learned

  • How Box uses Claude to power enterprise AI agents across use cases such as metadata extraction and search

  • A live demonstration of Claude Code and agent capabilities

  • Best practices for enterprise deployment
