Oct 8, 2026 — 12:00 – 1:00 PM PT

AI as an Engineering Leadership Multiplier

Most conversations about AI in engineering focus on how the individual contributor (IC) role is changing, but engineering leadership is changing too. Today's leaders are expected to absorb more context, make higher-quality decisions, stay hands-on, and create clarity across a growing surface area, all in the same finite amount of time. This session explores practical ways to use AI as a leadership multiplier without outsourcing judgment, accountability, or the human work of leadership.

This session is part of the Guest Lecture: Leadership in Engineering series. Views expressed are the speakers' own, not Anthropic's.

Featured speakers

  • Sudheer Anne

    Head of Engineering, Capital @ Stripe

What you’ll learn

  • Use AI to rapidly distill complex technical, organizational, and business context into the key decisions, risks, and open questions that need your attention.

  • Improve decision quality by using AI as a thought partner to pressure-test your choices, challenge assumptions, and surface alternatives.

  • Identify recurring leadership tasks that can become repeatable, AI-assisted workflows whose benefits compound over time.

  • Apply AI without giving up the parts of leadership that still require human judgment, accountability, trust, and authentic communication.
