On demand

Transforming financial analysis at scale: How BCI leverages Claude's Financial Analysis Solution

Join Anthropic and British Columbia Investment Management Corporation (BCI) for a deep dive into how AI tools like Claude’s Financial Analysis Solution are changing investment research and financial modeling. See real-world use cases from one of Canada’s leading institutional investors, explore advanced remote terminal capabilities, and discover how Model Context Protocol (MCP) integrations create seamless research workflows. The session pairs product demonstrations with implementation strategies proven in the field.

Featured speakers

  • Nicholas Lin

    Head of Product for Financial Services, Anthropic

  • Ally Mueller

    Go-to-Market (GTM), Anthropic

  • Ben Letalik

    Senior Director, Digital Transformation & Innovation, BCI

What you’ll learn

  • Real business impact: Examples of how BCI implements and uses AI in its investment processes

  • Remote terminal mastery: Live demonstrations of generating comprehensive Excel models, presentations, and expanded analytical outputs

  • MCP ecosystem power: A close look at the financial MCP integrations that transform research workflows

  • Implementation best practices: Proven strategies for deploying advanced financial analysis solutions at scale
