On demand

Best Practices: Claude for Excel and Claude for PowerPoint

This session is for professionals who are ready to move beyond one-off prompts and make Claude a reliable part of how they work, from first draft to final deliverable. We'll focus on the habits, setups, and techniques that turn Claude from a helpful tool into a true workflow accelerator.

Free trial offer. Valid payment method required. Offer expires April 1 and ends 30 days after redemption. After your 30-day free trial, your subscription automatically renews at the then-current Claude Pro price (plus applicable taxes) until you cancel. Cancel anytime in your account settings. Offer subject to the Consumer Terms of Service. If you are in the EU/EEA, you have the right to withdraw from this contract within 14 days of subscribing without giving any reason. By starting your free trial and accessing Claude Pro, you consent to immediate performance of the service and acknowledge that you will lose your right of withdrawal once you have fully accessed the digital content during the withdrawal period.

Featured speakers

  • Dan Mason

    Applied AI @ Anthropic

  • Emily Gray

    GTM @ Anthropic

  • Nicholas Lin

    Head of Product for Financial Services @ Anthropic

  • Lina Moufarreh

    Applied AI @ Anthropic

What you’ll learn

  • How to set up your files for success: help Claude understand your templates, slide masters, and data structures from the start, so its outputs fit into your existing workflow without heavy cleanup.

  • How to prompt with intent: move from basic requests to techniques that let you target specific slides or cells, chain edits without losing context, and get outputs that match your organization's standards and voice.

  • How to work across apps: Claude can now open and edit files in Excel and PowerPoint and pass context between them, so you can move a chart directly into a presentation without the usual copy-paste friction. We'll show you how to use this capability as part of an end-to-end workflow.

  • How to connect Claude to the tools you already use: with connectors for Google Drive, Gmail, and dozens of other enterprise tools, you can bring live data and context directly into your decks and spreadsheets without switching between apps.
