Jan 20, 2027 — 3:00 – 4:00 PM GMT

Best Practices for Government: Expanding Claude Across Your Department

You can access Claude through your cloud provider, and now you want to bring it to your teams. Where do you start?

Join us for a practical walkthrough of the path from first test to managed rollout of Claude Code and Claude Desktop on Amazon Bedrock, Google Cloud’s Agent Platform, or Microsoft Foundry.

Featured speakers

  • James Lowe

    Member of Technical Staff, Anthropic

  • Aidan Patrick

    Member of Technical Staff, Anthropic

  • Nini Mishra

    Public Sector Customer Success, Anthropic

What you’ll learn

  • What you need beyond model access: how to set up your gateway, cost tracking, managed settings, and device rollout

  • Who to bring in: for each area, who can give approval and who does the work

  • How to get started: a simple roadmap, plus a template worksheet to fill in for your own department

  • How Claude Managed Agents can run in the AWS environment you already trust
