On demand

Best Practices for Government: IT Modernization with Claude

Government teams run the services people count on, often on systems that are decades old. Hear directly from a government technology leader about modernizing a legacy system with Claude: what they learned and how peers can do the same securely.

Featured speakers

  • Chris Tonjes

    Chief Information Officer, DC Department of Employment Services

  • Chesley Chan

    Technical Staff, Public Sector, Anthropic

  • Michael Caracciolo

    Marketing, Public Sector, Anthropic

What you’ll learn

  • Where to start

  • How to keep your team in control

  • How to modernize securely

  • What’s new from Claude for CIOs and IT modernization leaders at U.S. public sector organizations
