Nov 17, 2026, 10:00–11:00 AM PT

Build Agents with the Claude Platform on Google Cloud

The full Claude Platform is now on Google Cloud. With Claude Models on Google Cloud (Anthropic managed), you can build agents that work with files, run code, use skills and handle long-running tasks, all from the Google Cloud account you already use. Anthropic operates the platform. Your team authenticates with its existing Google Cloud IAM credentials, and usage draws down your Google Cloud commitment and appears on a single Google Cloud invoice.

Join Anthropic and Google Cloud to see what you can build. You’ll watch an agent come together step by step, learn how setup and governance work in your Google Cloud project, and get your questions answered live in the chat.

Featured speakers

  • Roy Arsan

    Applied AI at Anthropic

  • Ivan Nardini

    Developer Relations Engineer (AI/ML) at Google Cloud

  • Esra Duygun

    Machine Learning & AI Specialist at Google Cloud

What you’ll learn

  • How to get started with your existing Google Cloud IAM credentials, with usage billed on your Google Cloud invoice and drawn down from your commitment

  • How to build an agent with code execution, the Files API, Agent Skills and the Advisor tool

  • How to manage cost and performance with prompt caching and batch processing
