On demand

Building Agents with Claude Opus 4.8: Live Demos with Letta and Browserbase

Join Charles, CEO and co-founder of Letta, and Shrey, growth engineer at Browserbase, alongside Omeed, a member of Anthropic's technical staff, for an inside look at how Letta and Browserbase are using Claude Opus 4.8 to power their agentic products.

In this webinar, they’ll share what makes the model uniquely suited to their use cases, the challenges they navigated, and the design decisions that unlocked the most value. Expect live product demos, honest reflections on what works, and practical takeaways you can apply immediately.

Whether you're evaluating Claude for your product or already building on it, this session delivers practical insights from two teams pushing the frontier of what agents can do.

Featured speakers

  • Omeed Mariani

    Applied AI @ Anthropic

  • Shrey Pandya

    Growth Engineer @ Browserbase

  • Charles Packer

    CEO / Co-Founder @ Letta

What you’ll learn

  • Two live product demos: See how Letta and Browserbase have integrated Claude Opus 4.8 into their products, with real workflows and results

  • Honest lessons learned: Hear what surprised these teams, what didn't work at first, and the decisions that unlocked the most value from the model

  • Q&A with practitioners: Put your questions to two product builders and an Anthropic team member who work with Opus 4.8 every day
