On demand

From 0 to 1: How Zingage Built AI-Powered Home Care on Claude

Victor Hunt, Co-Founder and CEO of Zingage, grew the company from a personal mission into an AI-powered platform serving 400+ home care agencies. In this session, Victor walks through how his team deployed Claude as the operational backbone for home care, automating scheduling, intake, billing, compliance, and crisis management.

You'll hear firsthand how Zingage navigated the challenges of building agentic AI in a regulated, high-stakes environment, and see live demonstrations of the solutions the team has developed.

Featured speakers

  • Victor Hunt

    Co-Founder and CEO @ Zingage

  • Araba Koomson

    Account Executive @ Anthropic

  • William Hu

    Applied AI @ Anthropic

What you’ll learn

  • From prototype to production in regulated healthcare: How Zingage architected and deployed Claude across 400+ agencies, including what worked, what didn't, and how the team built trust in a high-stakes care delivery setting

  • Live workflow demonstrations: See Claude automating scheduling, intake, billing, compliance, and crisis management in real time

  • Scaling agentic AI in healthcare and life sciences (HCLS): Practical lessons for founders and operators building on Claude in healthcare, plus Q&A with both Zingage and Anthropic's Applied AI team
