On demand

Building Claude Commerce Agents

AI is rapidly changing commerce, and consumer brands and platforms are moving to respond. In today's webinar, Ali Shazal will walk you through our new blueprints for consumer and merchant agents. He'll unpack reference implementations across retail, travel, telecom, and entertainment, and share unfiltered advice from his work with teams building these experiences on frontier AI. Bring your hardest questions on building, auth, latency, and more for the live Q&A during the session.

Featured speakers

  • Ali Shazal

    Applied AI @ Anthropic

  • Nick Hernandez

    GTM Lead for Commerce @ Anthropic

What you’ll learn

  • How to get started with the harnesses, patterns, and guardrails for consumer and merchant agents

  • Patterns of successful deployment

  • Key use cases across industries and applications
