On demand

Building Long-Running Agents for Finance with Rogo and Claude

During earnings season, an analyst covering around 20 companies can't attend every call. Much of the remaining work is manual and repetitive, such as coordinating across several parties or re-entering the same data. Yet many teams still think of an agent as a watchlist alert that only sends a notification.

Long-running, event-based agents work differently. They run in the background, wake up when something happens and carry work forward without someone prompting them. In this session, Anthropic and Rogo explore what makes these agents possible, and how Rogo brings them into real financial workflows.
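
To make the wake-on-event idea concrete, here is a minimal sketch of one way such a loop could look. It is not Rogo's or Anthropic's implementation. The in-process queue, the JSON state file, the event fields (id, type, company), the transcript_published event and every function name are hypothetical, and handle_event is a placeholder for the model and tool calls a real agent would make.

```python
import json
import queue
import tempfile
import threading
from pathlib import Path


def load_state(path):
    """Read saved progress, or start fresh if nothing has been saved yet."""
    if path.exists():
        return json.loads(path.read_text())
    return {"done": [], "drafts": {}}


def save_state(path, state):
    """Write to a temporary file, then rename it over the old state file."""
    tmp = path.with_suffix(".tmp")
    tmp.write_text(json.dumps(state))
    tmp.replace(path)


def handle_event(event, state):
    """Hypothetical placeholder: a real agent would call a model and tools here."""
    if event["type"] == "transcript_published":  # assumed event type
        company = event["company"]
        state["drafts"][company] = f"Draft notes on the {company} earnings call"


def run_agent(events, path):
    """Wait for events and carry work forward; None is the shutdown signal."""
    while True:
        event = events.get()  # blocks until something happens
        if event is None:
            return
        state = load_state(path)  # resume from whatever earlier runs saved
        if event["id"] in state["done"]:
            continue  # skip an event that was already handled
        handle_event(event, state)
        state["done"].append(event["id"])
        save_state(path, state)


if __name__ == "__main__":
    with tempfile.TemporaryDirectory() as folder:
        state_path = Path(folder) / "state.json"
        inbox = queue.Queue()  # assumed stand-in for a real event source
        worker = threading.Thread(target=run_agent, args=(inbox, state_path))
        worker.start()  # the agent now waits in the background
        inbox.put({"id": "e1", "type": "transcript_published", "company": "ACME"})
        inbox.put(None)
        worker.join()
        print(load_state(state_path)["drafts"])
```

In this sketch, the contrast with a watchlist alert is that the event starts a piece of work and the result is saved, so a later run can pick up where the last one stopped.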

Featured speakers

  • Nathan Wu

    Applied AI, Anthropic

  • Strib Walker

    Head of Product, Rogo

What you’ll learn

  • What long-running, event-based agents are, and what recent Claude models make possible

  • How to build one: triggers, keeping state across sessions, tools and computer use, and where a person checks in

  • How Rogo built agents for earnings season and manual finance workflows, including lessons and pitfalls

  • How to approach trust, security and rollout, and where to start
