On demand

Building on the Claude Platform: Claude Fable 5 and model orchestration patterns

The Claude lineup is wider than it has ever been: Fable 5 for frontier reasoning and long-horizon agentic work, Opus 4.8 for everyday complex tasks, Sonnet 5 as the workhorse default, and Haiku for speed and scale. This session gives developers a framework for deciding how to use Fable 5 as an advisor and when to delegate to other models.
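
One way to read that lineup is as a first-pass routing rule. Here is a minimal sketch, assuming each task can be tagged with a few yes/no traits. The `Task` fields, the `pick_model` function, and the order of the checks are hypothetical, and the returned strings are display names rather than API model identifiers.

```python
from dataclasses import dataclass


@dataclass(frozen=True)
class Task:
    # Hypothetical traits; a real system would derive these from its own workloads.
    frontier_reasoning: bool = False
    long_horizon: bool = False
    is_complex: bool = False
    needs_speed_or_scale: bool = False


def pick_model(task: Task) -> str:
    """Return a display name for the task (hypothetical rule, not an API model ID)."""
    # Assumption: capability needs are checked before speed or scale needs.
    if task.frontier_reasoning or task.long_horizon:
        return "Fable 5"
    if task.is_complex:
        return "Opus 4.8"
    if task.needs_speed_or_scale:
        return "Haiku"
    # Anything without a special need falls through to the workhorse default.
    return "Sonnet 5"


print(pick_model(Task(long_horizon=True)))          # Fable 5
print(pick_model(Task(needs_speed_or_scale=True)))  # Haiku
print(pick_model(Task()))                           # Sonnet 5
```

A static rule like this is only a starting guess; measured results on your own tasks should override it.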

Join Brad Abrams and Jeremy Hadfield, members of Anthropic’s Technical Staff, for a look at how to build an eval suite from your own tasks and use it to decide which work moves to Fable 5. From there, they walk through the advisor strategy, an orchestration pattern in which Fable 5 sets the strategy and a smaller, cheaper model does the work. The pairing often matches frontier-level results at a fraction of the token cost. You’ll see how the pattern runs on the Claude Platform and review eval results on intelligence and cost.
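
To make the division of labor concrete, here is a minimal sketch of one possible advisor loop, not the Claude Platform implementation shown in the session. It assumes the advisor writes a plan up front and is consulted again only when the executor gets stuck. The `STUCK` signal, the prompt prefixes, the `max_advice` cap, and both stub models are hypothetical stand-ins for real API calls.

```python
from dataclasses import dataclass, field
from typing import Callable

Model = Callable[[str], str]  # prompt in, text out
STUCK = "STUCK"  # hypothetical signal the executor returns when it needs help


@dataclass
class Trace:
    outputs: list[str] = field(default_factory=list)
    advisor_calls: int = 0
    executor_calls: int = 0


def run_with_advisor(
    task: str, advisor: Model, executor: Model, max_advice: int = 3
) -> Trace:
    trace = Trace()
    # The advisor sets the strategy once; assumption: one step per line.
    plan = advisor(f"PLAN: {task}").splitlines()
    trace.advisor_calls += 1
    for step in plan:
        # The cheaper model attempts every step on its own first.
        result = executor(step)
        trace.executor_calls += 1
        # Escalate only when stuck, and only while advisor calls remain.
        while result == STUCK and trace.advisor_calls < max_advice:
            hint = advisor(f"HINT: {step}")
            trace.advisor_calls += 1
            result = executor(f"{step} | {hint}")
            trace.executor_calls += 1
        trace.outputs.append(result)
    return trace


def fake_advisor(prompt: str) -> str:
    # Hypothetical stub standing in for the frontier model.
    if prompt.startswith("PLAN:"):
        return "read logs\nfind root cause\nwrite fix"
    return "check the retry config"


def fake_executor(prompt: str) -> str:
    # Hypothetical stub that gets stuck on one step until it receives a hint.
    if prompt == "find root cause":
        return STUCK
    return f"done: {prompt}"


trace = run_with_advisor("fix the flaky job", fake_advisor, fake_executor)
print(trace.advisor_calls, trace.executor_calls)  # 2 4
```

The cap on advisor calls bounds how often the expensive model runs; once it is reached, a step that is still stuck is recorded as `STUCK` rather than retried.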

Who should attend: Heads of AI, platform engineering and architecture leaders who own model strategy and internal evals, and developers building agents and orchestration on the API.

Featured speakers

  • Brad Abrams

    Product Manager, Anthropic

  • Jeremy Hadfield

    Applied AI, Anthropic

What you’ll learn

  • Build an eval suite that is scoped to your own tasks and survives model upgrades

  • Choose the right model for the right task on the Claude Platform

  • Apply the advisor and orchestrator strategies, and recognize when Fable or Opus should plan and delegate while Sonnet and Haiku execute

  • Manage cost with effort levels, prompt caching, batch processing, and task budgets
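
The eval and model-selection topics above fit together in a small loop. This is a minimal sketch, assuming a simple policy of picking the cheapest model that clears a pass-rate target for each task category; the session may use a different method. The `Case` and `Candidate` types, the 0.9 target, the cost figures, and the stub models are all hypothetical placeholders, not real prices or eval results.

```python
from collections import defaultdict
from dataclasses import dataclass
from typing import Callable, Optional


@dataclass(frozen=True)
class Case:
    category: str
    prompt: str
    check: Callable[[str], bool]  # grades the output, independent of the model


@dataclass(frozen=True)
class Candidate:
    name: str
    cost_per_call: float  # hypothetical relative units, not real pricing
    run: Callable[[str], str]


def assign_models(
    cases: list[Case], candidates: list[Candidate], target: float = 0.9
) -> dict[str, Optional[str]]:
    """Map each category to the cheapest candidate meeting the target, else None."""
    by_category: dict[str, list[Case]] = defaultdict(list)
    for case in cases:
        by_category[case.category].append(case)

    ranked = sorted(candidates, key=lambda m: m.cost_per_call)
    assignment: dict[str, Optional[str]] = {}
    for category, group in by_category.items():
        assignment[category] = None
        for model in ranked:
            passed = sum(case.check(model.run(case.prompt)) for case in group)
            if passed / len(group) >= target:
                assignment[category] = model.name
                break  # cheapest passing model wins
    return assignment


def cheap_stub(prompt: str) -> str:
    # Hypothetical weak model: adds only the first two terms.
    return str(sum(int(x) for x in prompt.split("+")[:2]))


def frontier_stub(prompt: str) -> str:
    # Hypothetical strong model: adds every term.
    return str(sum(int(x) for x in prompt.split("+")))


cases = [
    Case("short", "1+2", lambda out: out == "3"),
    Case("short", "4+5", lambda out: out == "9"),
    Case("long", "1+2+3", lambda out: out == "6"),
    Case("long", "2+2+2+2", lambda out: out == "8"),
]
candidates = [
    Candidate("frontier-stub", 10.0, frontier_stub),
    Candidate("cheap-stub", 1.0, cheap_stub),
]

assignment = assign_models(cases, candidates)
print(assignment)  # {'short': 'cheap-stub', 'long': 'frontier-stub'}
```

Because the cases and checks never name a model, an upgrade only means adding a candidate and rerunning the same suite.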
