On demand

Building Products on Claude Opus 4.6 — A Customer Success Story with Shortcut and Hex

See what's possible when world-class product teams build on Claude Opus 4.6, a model that changed the game for some of the startups building with Anthropic. Join Nico, co-founder of Shortcut, and Olivia, product lead at Hex, alongside Carly from Anthropic's Applied AI team, for an inside look at how two innovative companies are using Opus 4.6 to power sophisticated AI experiences.

In this webinar, you'll hear directly from two product builders with deep experience running Claude Opus 4.6 in production. They'll share what makes this model uniquely powerful for their use cases, the challenges they navigated, and the design decisions that made the difference. Expect live product demos, honest reflections on what works, and a practical prompting guide from Anthropic to help you get started.

Whether you're evaluating Opus 4.6 for your product or already building on it, this session will give you concrete, practitioner-level insights you can use immediately.

Featured speakers

  • Olivia Koshy

    Product Lead @ Hex

  • Nico Christie

    Co-Founder and Chief Product Officer @ Shortcut

  • Carly Ryan

    Applied AI @ Anthropic

What you’ll learn

  • Two live product demos — See Shortcut and Hex demonstrate how they've integrated Claude Opus 4.6 into their products, with real workflows and real results

  • Beyond code generation — Learn how both companies are using Opus 4.6 for sophisticated, non-coding use cases that push the frontier of what AI can do inside a product

  • Prompting in production — Get Anthropic's practical prompting guide for Opus 4.6 and hear how both teams think about prompting strategy at scale

  • Honest lessons learned — Hear what surprised these teams, what didn't work at first, and the decisions that unlocked the most value from the model

  • Q&A with practitioners — Ask your questions to two product builders and an Anthropic team member who work with Opus 4.6 every day
