On demand

Building Products on Claude Opus 4.7: A Customer Success Story with Solve Intelligence and Blitzy

Join founders and product leaders from Solve Intelligence and Blitzy, alongside a member of Anthropic's team, for an inside look at how the two companies use Claude to power AI products in two frontier domains: intellectual property (Solve Intelligence) and the full software development lifecycle (Blitzy).

In this webinar, you'll hear directly from practitioners who run Claude in production. They'll share what makes the model a strong fit for their use cases, the challenges they navigated, and the design decisions that delivered the most value. Expect live product demos, honest reflections on what works, and practical takeaways you can apply immediately.

Whether you're evaluating Claude for your product or already building on it, this session offers concrete, hands-on insights from two teams pushing the limits of what AI can do inside a product.

Featured speakers

  • Marius Buleandra

    Applied AI Team @ Anthropic and Former YC Founder

  • Sanj Ahilan

    Co-founder and Chief Research Officer @ Solve Intelligence

  • Sid Pardeshi

    Co-founder and CTO @ Blitzy

What you'll learn

  • Two live product demos: See how Solve Intelligence and Blitzy have integrated Claude into their products, with real workflows and real results

  • Prompting in production: Get Anthropic's practical guidance and hear how both teams approach prompting strategy at scale

  • Honest lessons learned: Hear what surprised these teams, what didn't work at first, and which decisions made the biggest difference
