On demand

Building with Claude Code: Inside Notion's AI development workflow

This webinar showcases Notion's partnership with Anthropic in shaping the future of AI-assisted development. We'll explore three key stories: how Notion served as a design partner in Claude Code's early development, providing critical feedback that shaped the product and how Notion's engineering teams deploy Claude Code today across their organization to accelerate development workflows.

Through live demos and candid conversation, we'll share practical insights on using Claude Sonnet 4.5 to transform how developers work, drawn from the Notion engineering leaders who live this transformation daily.

Featured speakers

  • Wyatt Horan

    Applied AI @ Anthropic

  • Ben Kraft

    Software Engineer, AI Dev Experience @ Notion

  • MJ Felix

    Product Manager @ Notion

  • Sharabesh Ramesh

    Software Engineer @ Notion

What you’ll learn

  • Notion's GenAI infrastructure priorities and how the company approaches AI development

  • How to use Claude Code with Notion through MCP

  • Notion's experience as a Claude Code design partner and the feedback that shaped the product

  • How Notion engineers use Claude Code in their daily workflows
