On demand

Building with Claude in Europe: Agent Fundamentals

Join Anthropic and Mesh-AI for a technical deep dive into building production-ready AI agents with Claude. Learn the fundamentals of agentic AI, explore real-world deployments with European customers, and discover how to evaluate and deploy agents safely and at scale.

Featured speakers

  • Adriaan Engelbrecht

    Applied AI @ Anthropic

  • Steve Bryen

    CTO @ Mesh-AI

What you’ll learn

  • The difference between workflows and agents, the philosophical foundations of “agency”, and what distinguishes truly agentic systems from traditional automation.

  • The technical fundamentals of agent development, taught through hands-on demos.

  • Practical approaches to assessing agentic capabilities and ensuring your agents meet performance benchmarks.

  • How to use Claude Agents in production.

  • Insights from customer deployments across Europe, covering deployment patterns, regulatory considerations, and measurable outcomes.
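
As a taste of the workflow-versus-agent distinction and of benchmarking an agent, here is a minimal sketch, assuming a common reading of the terms: a workflow follows steps fixed in code, while an agent lets a model pick the next step in a loop. It is not material from the session and it does not call the Claude API. The order data, the tools (lookup_order, draft_reply), the stub_model stand-in, the step limit, and the test cases are all hypothetical.

```python
from typing import Callable

# Hypothetical data and tools, invented for illustration only.
ORDERS = {"A1": "delayed", "B2": "delivered"}
TOOLS: dict[str, Callable[[str], str]] = {
    "lookup_order": lambda order_id: f"order {order_id} is {ORDERS[order_id]}",
    "draft_reply": lambda status: f"Sorry, {status}.",
}

History = list[tuple[str, str]]  # (action, result) pairs
Decider = Callable[[History], tuple[str, str]]  # returns (action, argument)


def workflow(order_id: str) -> str:
    """Workflow: the code fixes the sequence of tool calls in advance."""
    status = TOOLS["lookup_order"](order_id)
    return TOOLS["draft_reply"](status)


def agent(task: str, decide: Decider, max_steps: int = 5) -> str:
    """Agent loop: `decide` chooses each action from the history so far."""
    history: History = [("task", task)]
    for _ in range(max_steps):  # assumed step limit to stop runaway loops
        action, argument = decide(history)
        if action == "finish":
            return argument
        history.append((action, TOOLS[action](argument)))
    raise RuntimeError("step limit reached without a final answer")


def stub_model(history: History) -> tuple[str, str]:
    """Hypothetical stand-in for a model call; uses hard-coded rules."""
    last_action, last_result = history[-1]
    if last_action == "task":
        return "lookup_order", last_result
    if last_action == "lookup_order" and "delayed" in last_result:
        return "draft_reply", last_result
    return "finish", last_result


def pass_rate(run: Callable[[str], str], cases: list[tuple[str, str]]) -> float:
    """Fraction of cases whose output exactly matches the expected answer."""
    return sum(run(task) == expected for task, expected in cases) / len(cases)


# Hypothetical benchmark: apologize only when the order is delayed.
CASES = [
    ("A1", "Sorry, order A1 is delayed."),
    ("B2", "order B2 is delivered"),
]

print(pass_rate(workflow, CASES))  # 0.5
print(pass_rate(lambda task: agent(task, stub_model), CASES))  # 1.0
```

The scores here say nothing about which approach is better, since a single branch would fix this workflow. The point is where control lives: in the workflow it sits in the code, and in the agent it sits in the decide function, which a real system would likely back with a model call.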
