On demand

Building with MCP and Claude Code: Sentry's 0 to 1 Story

Discover how leading organizations are transforming their workflows with the Model Context Protocol (MCP) and Claude Code. Join David Cramer, CPO and Co-Founder at Sentry, alongside Jeremy Hadfield and Ilana Nathans from Anthropic, as they share real-world implementation stories and practical strategies for success.

In this webinar, David walks through Sentry's adoption of MCP and Claude Code, from initial exploration to production deployment. Learn how his team integrated Claude into its development workflows, which challenges it overcame, and what measurable impact it saw on productivity and code quality. You'll hear firsthand insights on building with agentic AI tools and see live demonstrations of the solutions the team has built.

Whether you're just getting started with Claude Code or looking to scale your MCP implementation, this session offers practical takeaways from a technical leader with hands-on experience.

Featured speakers

  • David Cramer

    CPO and Co-Founder @ Sentry

  • Jeremy Hadfield

    Applied AI @ Anthropic

  • Ilana Nathans

    GTM Team @ Anthropic

What you’ll learn

  • Real customer implementation – Hear David's firsthand account of taking MCP and Claude Code from prototype to production at Sentry, including the decision-making process, technical architecture choices, team adoption strategies, and lessons learned along the way

  • MCP in action – See live demonstrations of how Sentry uses the Model Context Protocol with Claude in the solutions it has built

  • Claude Code workflows – Learn practical use cases for Claude Code in professional development environments, from code review automation to complex refactoring tasks

  • Overcoming challenges – Get an honest look at the obstacles Sentry faced during implementation and the solutions that worked, so you can avoid common pitfalls in your own deployment

  • Q&A with technical experts – Get your questions about scaling agentic AI in your organization answered by both a customer practitioner and Anthropic's Applied AI team
