On demand

Building with the Claude 5.5 Family: Choosing the Right Model and Getting More from Every Token

Claude Sonnet 5.5 joins Opus 5.5 on the Claude Platform as a faster, lower-cost complement.

In this session, Anthropic’s research team walks through how we built the 5.5 models and what we found in testing. You’ll learn which workloads still gain the most from frontier intelligence and which are ready to move to a faster, cheaper model.

Then our Applied AI team puts those findings into practice. We’ll show how to build evals from your own tasks, use them to choose the right model and hill-climb on quality (change one thing at a time and keep only what raises the score), and bring cost per task down with effort levels, prompt caching, and orchestration. Send your questions when you register or in chat during the session.
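
For a feel of what an eval-driven loop can look like, here is a minimal sketch, not the method shown in the session. It assumes each task has a pass/fail check and that quality is improved by greedy hill-climbing over system-prompt edits. Every name (`Task`, `pass_rate`, `hill_climb`, `stub_model`) and both toy tasks are hypothetical, and the stub stands in for a real model call.

```python
from dataclasses import dataclass
from typing import Callable

# Assumption: a model is any callable (system_prompt, user_prompt) -> text.
Model = Callable[[str, str], str]


@dataclass(frozen=True)
class Task:
    """Hypothetical eval case: one prompt plus a pass/fail check."""
    prompt: str
    check: Callable[[str], bool]


def pass_rate(model: Model, system: str, tasks: list[Task]) -> float:
    """Fraction of tasks whose output passes its check."""
    passed = sum(task.check(model(system, task.prompt)) for task in tasks)
    return passed / len(tasks)


def hill_climb(
    model: Model,
    start: str,
    edits: list[Callable[[str], str]],
    tasks: list[Task],
) -> tuple[str, float]:
    """Greedily keep any prompt edit that strictly raises the pass rate."""
    best, best_score = start, pass_rate(model, start, tasks)
    improved = True
    while improved:  # stop once a full pass over the edits finds no gain
        improved = False
        for edit in edits:
            candidate = edit(best)
            score = pass_rate(model, candidate, tasks)
            if score > best_score:
                best, best_score, improved = candidate, score, True
    return best, best_score


def stub_model(system: str, prompt: str) -> str:
    """Hypothetical stand-in for a real API call."""
    answer = {"2+2": "4", "3*5": "15"}[prompt]
    return answer if "Number only." in system else f"The answer is {answer}."


tasks = [
    Task("2+2", lambda out: out == "4"),
    Task("3*5", lambda out: out == "15"),
]
edits = [lambda s: s + " Be friendly.", lambda s: s + " Number only."]

best_prompt, best_score = hill_climb(stub_model, "Solve it.", edits, tasks)
print(best_prompt, best_score)  # Solve it. Number only. 1.0
```

Because the model is passed in as an argument, the same task list can be rerun against a different model to compare the two. In practice you would likely hold out some tasks so the prompt doesn’t overfit to the ones it climbed on.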

Featured speakers

  • Lucas Gonzalez

    Research Product Manager @ Anthropic

  • Ben Lehrburger

    Member of Technical Staff, Applied AI @ Anthropic

What you’ll learn

  • How we built Opus 5.5 and Sonnet 5.5, what we found in testing, and which tasks to run on each

  • How to compare models by cost per task, including how a larger model at lower effort stacks up against a smaller one at higher effort

  • How to build an eval suite from your own tasks, reuse it as new Claude models ship, and hill-climb on quality

  • How to lower cost per task with effort levels, prompt caching, and orchestration in which Opus 5.5 plans and Sonnet 5.5 executes
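
The cost-per-task comparison in this list can be sketched with simple arithmetic. This is one possible framing, assuming cost per task means total token cost divided by pass rate and that higher effort shows up as more output tokens. All prices, token counts, pass rates, and names are made-up placeholders, not Claude pricing or test results, and the one-time cost of writing to the cache is ignored.

```python
from dataclasses import dataclass


@dataclass(frozen=True)
class Prices:
    """Dollars per million tokens."""
    input: float
    cached_input: float
    output: float


@dataclass(frozen=True)
class Usage:
    """Average tokens for one call."""
    input: int
    cached_input: int
    output: int


def call_cost(prices: Prices, usage: Usage) -> float:
    """Dollar cost of one call, billing cached input at its own rate."""
    total = (
        usage.input * prices.input
        + usage.cached_input * prices.cached_input
        + usage.output * prices.output
    )
    return total / 1_000_000


def cost_per_success(calls: list[tuple[Prices, Usage]], pass_rate: float) -> float:
    """Cost of all calls in one attempt, divided by the share that succeed."""
    return sum(call_cost(p, u) for p, u in calls) / pass_rate


# Hypothetical placeholder prices, not real Claude pricing.
LARGE = Prices(input=10.0, cached_input=1.0, output=50.0)
SMALL = Prices(input=2.0, cached_input=0.2, output=10.0)

# Hypothetical usage and pass rates; substitute numbers from your own evals.
configs = {
    "large, low effort": ([(LARGE, Usage(2000, 8000, 500))], 0.90),
    "small, high effort": ([(SMALL, Usage(2000, 8000, 4000))], 0.75),
    # One planning call on the large model, one execution call on the small one.
    "large plans, small executes": (
        [(LARGE, Usage(2000, 0, 300)), (SMALL, Usage(500, 8000, 1000))],
        0.85,
    ),
}

costs = {name: cost_per_success(*config) for name, config in configs.items()}
for name, cost in sorted(costs.items(), key=lambda item: item[1]):
    print(f"{name}: ${cost:.4f} per successful task")
```

Dividing by pass rate charges each setup for its failures, so a model with cheaper tokens can still cost more per finished task. Which setup wins depends entirely on the numbers you measure.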
