On demand

Claude Code Advanced Patterns: Subagents, MCP, and Scaling to Real Codebases

You’ve completed your first tasks with Claude Code. You know how to give it context, review its output, and land a commit. This session covers what comes next: the patterns that separate teams that use Claude Code occasionally from teams that have made it part of how they ship every day.

We’ll go deep on subagents and hooks for orchestrating multi-step work, MCP integrations that connect Claude Code to your internal tools and services, and the context strategies that keep it effective in large, messy, real-world codebases.
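
To make the hooks topic concrete, here is a minimal sketch of a guardrail hook, not material from the session. It assumes a pre-tool-use hook that receives the pending call as JSON on stdin (with tool_name and tool_input.command fields) and that exit code 2 blocks the call and passes stderr back to Claude; check both against the current hooks documentation. The check function, the blocked patterns, and the --hook flag are hypothetical.

```python
import json
import re
import sys

# Hypothetical patterns for illustration; not a complete deny list.
BLOCKED = [
    re.compile(r"\brm\s+-rf\b"),
    re.compile(r"\bgit\s+push\b.*--force\b"),  # also matches --force-with-lease
]


def check(event: dict) -> tuple[int, str]:
    """Hypothetical helper: return (exit code, message) for one tool call."""
    # Assumption: shell calls arrive with tool_name "Bash".
    if event.get("tool_name") != "Bash":
        return 0, ""
    # Assumption: the shell command is at tool_input.command.
    command = event.get("tool_input", {}).get("command", "")
    for pattern in BLOCKED:
        if pattern.search(command):
            # Assumption: exit code 2 blocks the call.
            return 2, f"Blocked by guardrail: {pattern.pattern}"
    return 0, ""


def main() -> None:
    code, message = check(json.load(sys.stdin))
    if message:
        print(message, file=sys.stderr)
    sys.exit(code)


# "--hook" is a hypothetical flag of this script; stdin is read only when it is set.
if __name__ == "__main__" and "--hook" in sys.argv[1:]:
    main()
```

Pattern matching like this catches common mistakes but is easy to sidestep (rm -fr would pass), so treat it as a backstop alongside permission settings rather than a security boundary.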

Featured speakers

  • Lizzie Alvarado Ford

    Applied AI @ Anthropic

  • Alon Krifcher

    Applied AI @ Anthropic

  • Kacie Jenkins

    Claude Code Marketing @ Anthropic

What you’ll learn

  • How subagents and hooks turn Claude Code into an orchestrator that runs tasks in parallel, enforces guardrails, and chains tool calls without you babysitting every step

  • How to wire Claude Code to your internal services with MCP, and how to tell when a custom tool is worth building and when a script will do

  • Strategies for large repos: structuring CLAUDE.md for monorepos, managing context windows across hundreds of thousands of lines, and keeping Claude focused on the task at hand

  • Where teams are putting Claude Code in their CI pipelines: automated PR review, test generation, and the patterns that catch regressions before a human reviewer sees them
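
As one illustration of the CI topic, here is a minimal sketch of an automated PR review step, not the speakers’ setup. It assumes the claude CLI is installed and authenticated on the runner, that its non-interactive mode (claude -p) accepts a diff piped on stdin, and that the base branch has been fetched. The prompt, the VERDICT line convention, and the run and review_pr helpers are hypothetical.

```python
import subprocess
import sys
from typing import Callable, Optional

# Hypothetical prompt and verdict convention, chosen for this sketch.
PROMPT = (
    "Review this diff for likely regressions. "
    "End with exactly one line: VERDICT: PASS or VERDICT: FAIL."
)


def run(cmd: list[str], stdin: Optional[str] = None) -> str:
    """Hypothetical helper: run a command, return stdout, raise on failure."""
    result = subprocess.run(
        cmd, input=stdin, capture_output=True, text=True, check=True
    )
    return result.stdout


def review_pr(base: str, runner: Callable[..., str] = run) -> int:
    """Hypothetical helper: return 0 to pass the CI step, 1 to fail it."""
    # Three dots: changes on HEAD since its merge base with the base branch.
    diff = runner(["git", "diff", f"{base}...HEAD"])
    if not diff.strip():
        return 0  # nothing to review
    # Assumption: "claude -p" reads the piped diff and prints its reply.
    report = runner(["claude", "-p", PROMPT], diff)
    print(report)
    lines = report.strip().splitlines()
    # Fail closed: anything other than an explicit PASS fails the step.
    return 0 if lines and lines[-1].strip() == "VERDICT: PASS" else 1


# Example CI invocation (hypothetical file name): python review_pr.py origin/main
if __name__ == "__main__" and len(sys.argv) > 1:
    sys.exit(review_pr(sys.argv[1]))
```

Failing closed keeps a missing or malformed verdict from passing silently. Because model output can vary between runs, a team might start with this as an advisory check before making it required.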
