On demand

Claude Code for State and Local Governments

A live, demo-first session on how state, local, and education (SLED) IT and digital services teams are using Claude Code to understand and safely change legacy systems, and to ship new constituent-facing services in days instead of quarters.

State and local agencies don’t have a shortage of engineering work; they have a shortage of engineers who understand the systems they inherited. Benefits eligibility on COBOL. Permitting on aging .NET. Tax and DMV systems whose original authors retired two budget cycles ago. Every mandated rule change is a risk because nobody is sure what else it touches.

The same teams are also on the hook for new digital services (online applications, status portals, public dashboards) that sit in the backlog while the legacy estate absorbs every available hour.

Anthropic is here to help. Claude Code, Anthropic’s agentic coding tool, runs in your developers’ terminals, works directly on the repo in front of them, and handles the multi-step engineering work that normally takes a sprint: reading and explaining an undocumented system, generating the missing tests, making a targeted change with confidence, or scaffolding a new service end to end.

This session shows these capabilities live. We’ll start with a brief overview of Claude Code and how state and local governments are deploying it against real use cases. Next, we’ll run a two-part demo covering a policy change and a modernization assessment on a real benefits app. Last, we’ll open the floor for your questions.

Featured speakers

  • Michael Lai

    Public Sector GTM @ Anthropic

  • Lizzie Alvarado Ford

    Applied AI @ Anthropic

What you’ll learn

  • Where Claude Code fits in state and local engineering right now: legacy comprehension and documentation, test generation, safe targeted changes, and new-service delivery.

  • How terminal-based, repo-local deployment can help you scale beyond pilots.

  • How to get started.
