On demand

Claude Code Best Practices: Power User Insights from Lightspeed Portfolio Companies

Join Anthropic for an intimate technical session on its best practices for getting the most from Claude Code.

This exclusive event features power users sharing advanced techniques, quantified ROI insights, and practical guidance on moving from traditional coding to supervising AI-powered development. You’ll see live demonstrations of the subagents, hooks, and advanced workflows that top technical leaders use to 10x their productivity.

Featured speakers

  • Thariq Shihipar

    Claude Code @ Anthropic

  • Adam Mhatre

    Co-founder & CTO @ Photonium

  • Matt Moore

    Founder & CTO @ Chainguard

What you’ll learn

  • Advanced Claude Code techniques - Real implementations of subagents, hooks, and multi-agent workflows from power users

  • ROI and workflow transformation - Quantified productivity gains and before-and-after comparisons of development processes

  • Strategies for scaling adoption - How senior engineers successfully transition teams from individual-contributor workflows to supervising AI-powered development

  • Best practices from the field - Proven patterns from companies spending $10k+/year on Claude Code