On demand

Claude Code in Financial Services: From Analyzing Data to Modernizing Legacy Systems

Join Anthropic's technical leaders and our internal finance team for an exclusive deep dive into how Claude Code transforms financial services development workflows.

See live demonstrations of real-world applications, including analyzing massive trading datasets, creating forecasts, and migrating legacy COBOL systems to the cloud.

Learn proven best practices from major banks and get actionable guidance on speeding up migrations and reducing manual code review overhead.

Featured speakers

  • Janak Sevak

    Applied AI, Anthropic

  • Dante Delemos

    Financial Services, Anthropic

  • Aaron Slodowitz

    Finance and Strategy, Anthropic

What you’ll learn

  • Financial services best practices: Proven workflows for trading data analysis, risk modeling, and regulatory compliance

  • Legacy code modernization: Practical approaches to COBOL-to-cloud migrations and mainframe modernization

  • Live demonstrations: Real examples of Claude Code tackling complex financial datasets and system architectures, with quantified improvements in migration speed and code efficiency
