On demand

Claude Code for Data Engineering

Data engineers are well acquainted with fire drills. A pipeline breaks, but no one knows why or what's affected downstream. A user reports stale data, but it takes hours to track down the upstream failure. A KPI shifts, and the cause is buried somewhere in three simultaneous PRs.

This session covers how Anthropic's data engineering team hands much of that reactive work to Claude, freeing engineers to focus on the higher-level architecture that prevents these issues in the first place. We'll walk through the failure modes to watch for and demo the Claude Code workflows we use every day.

What you’ll learn

  • How to design a Claude-powered triage workflow that aggregates operational signals, filters out noise, and surfaces action items

  • How to use Claude to investigate a pipeline failure, then orchestrate remediation across the whole class of similar failures

  • How to build automated review bots with Claude that encode known pain points as rules, so violations are caught at PR time

  • How to write requirements and design documents through iterative dialogue with Claude, structured so both human teammates and Claude sessions can act on them
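
To make the triage topic concrete, here is a minimal sketch of one way signals might be aggregated before Claude sees them: drop low-severity noise, remove duplicates, and group the remaining alerts under their most-upstream alerting table. This is an illustration, not the workflow shown in the session. The Signal schema, the 1 to 5 severity scale, the threshold, the acyclic lineage map, the table names, and all helper functions are hypothetical.

```python
from collections import defaultdict
from dataclasses import dataclass


@dataclass(frozen=True)
class Signal:
    """Hypothetical operational signal (assumed schema)."""
    table: str
    kind: str
    severity: int  # assumed scale: 1 (info) to 5 (critical)


def root_causes(table, upstream, alerting):
    """Hypothetical helper: most-upstream alerting tables feeding `table`.

    Assumes the lineage map `upstream` has no cycles.
    """
    roots = set()
    for parent in upstream.get(table, ()):
        roots |= root_causes(parent, upstream, alerting)
    # Blame this table only if none of its ancestors is alerting.
    if not roots and table in alerting:
        roots.add(table)
    return roots


def triage(signals, upstream, min_severity=3):
    """Hypothetical helper: filter, deduplicate, and group by root cause."""
    # The set comprehension drops noise and exact duplicates in one pass.
    kept = {s for s in signals if s.severity >= min_severity}
    alerting = {s.table for s in kept}
    groups = defaultdict(set)
    for signal in kept:
        for root in root_causes(signal.table, upstream, alerting):
            groups[root].add(signal)
    # Highest severity first; ties broken by table name.
    return sorted(
        groups.items(),
        key=lambda item: (-max(s.severity for s in item[1]), item[0]),
    )


def build_prompt(groups):
    """Hypothetical helper: render the groups as a prompt for Claude."""
    lines = ["For each suspected root cause, propose next actions:"]
    for root, members in groups:
        detail = ", ".join(sorted(f"{s.table}:{s.kind}" for s in members))
        lines.append(f"- {root} ({detail})")
    return "\n".join(lines)


# Hypothetical lineage (table -> its direct upstream tables) and alerts.
upstream = {"orders_daily": ["orders_raw"], "revenue_kpi": ["orders_daily"]}
signals = [
    Signal("orders_raw", "job_failed", 5),
    Signal("orders_raw", "job_failed", 5),  # duplicate alert
    Signal("revenue_kpi", "stale", 4),
    Signal("users_raw", "schema_change", 3),
    Signal("clicks_raw", "slow_run", 1),  # below the threshold
]

groups = triage(signals, upstream)
print(build_prompt(groups))
```

In this sketch, five alerts collapse into two suspected root causes, and the stale KPI is attributed to the failed orders_raw job. Doing the deterministic filtering in ordinary code keeps the prompt short and leaves the judgment call (what to do about each root cause) to Claude.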
