On demand

Claude Code for Financial Services: Learn from Boris Cherny, Head of Claude Code

Join Boris Cherny, the inventor of Claude Code, for a hands-on session built for financial services industry (FSI) engineering teams.

See live demonstrations of Claude Code and the Agent SDK powering real workflows, from software engineering (SWE) agents that accelerate development to compliance and claims agents that automate complex review processes.

You'll also hear how other financial services teams are putting these tools into production, and you'll learn practical approaches to apply to your own deployments.

Target audience: Technical teams looking to deepen their Claude Code deployments

Featured speakers

  • Boris Cherny

    Head of Claude Code @ Anthropic

  • Brigitte Canty

    GTM for Financial Services @ Anthropic

  • Charmaine Lee

    Applied AI @ Anthropic

What you’ll learn

  • How to build agents for FSI workflows using Claude Code and the Agent SDK

  • Best practices for deploying SWE, compliance, and claims agents in production

  • Practical approaches other financial services engineering teams are using to accelerate development
