On demand

Claude Code for Semiconductor Teams: Live AMA with Anthropic’s Applied AI Team

Join Anthropic’s Applied AI team for a session built specifically for semiconductor engineers and leaders, whether you work in design, verification, or physical implementation, or drive AI innovation across the organization.

Learn how leading hardware and software engineering teams are moving beyond autocomplete to build AI-native semiconductor workflows that shorten software development lifecycle (SDLC) timelines and accelerate manufacturing R&D.

Bring your questions! This is an open AMA (ask me anything): ask Eric, Mahima, and Jeff about what’s working, what’s not, and where Claude’s capabilities are heading.

Featured speakers

  • Eric Burns

    Applied AI @ Anthropic

  • Mahima Rupakula

    Applied AI, Hardware Design @ Anthropic

  • Jeff Garcia

    Go-to-Market (GTM) @ Anthropic

What you’ll learn

  • What “project-level task execution” looks like in practice for hardware design workflows, and why it’s a step change beyond line-level autocomplete

  • How to integrate Claude Code into your existing engineering environment using Model Context Protocol (MCP) servers

  • Where Claude’s capabilities stand for semiconductor use cases, and what’s on the roadmap
