On demand

Claude Code: Foundations

New to Claude Code? You’re in the right place.

Join Anthropic's Claude Code specialist team for a hands-on introduction to Claude Code, the agentic coding tool that lives in your terminal and your repo. In one hour, we'll go from a fresh install to a fixed bug, teach Claude the rules of your codebase, and show how teams scale a single agent into a fleet. Expect live demos throughout, all run against a real service.

What you’ll learn

  • What Claude Code is and how to hand it your first task: install the CLI, point it at a real repo, run the agentic loop (read, plan, act, observe) on a live bug, and use plan mode to review the strategy before Claude executes it.

  • How to teach Claude Code the way your codebase works: use CLAUDE.md as the project briefing, /init and /clear to manage context, and skills, plugins, and sub-agents to encode your team's standards and best practices.

  • How to scale from one agent to a fleet: connect your existing systems (Jira, GitHub, internal databases) via the Model Context Protocol (MCP), choose the right model for the job (Opus for planning, Sonnet for daily execution), and move from one-off tasks to parallel agent teams as your needs grow.
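
The model split in the last topic (Opus for planning, Sonnet for daily execution) can be pictured as one planner fanning work out to parallel workers. The following is a rough sketch of that pattern, not how Claude Code runs agent teams: call_model is a hypothetical stub rather than a real API, and the model labels, goal, and subtasks are illustrative assumptions.

```python
from concurrent.futures import ThreadPoolExecutor

# Illustrative labels only, not real model identifiers.
MODEL_FOR_ROLE = {"plan": "opus", "execute": "sonnet"}


def call_model(model: str, prompt: str) -> str:
    """Hypothetical stub: echo which model would handle the prompt."""
    return f"[{model}] {prompt}"


def run_team(goal: str, subtasks: list[str]) -> tuple[str, list[str]]:
    # One planning call goes to the planning model.
    plan = call_model(MODEL_FOR_ROLE["plan"], f"plan: {goal}")
    worker = MODEL_FOR_ROLE["execute"]
    # Subtasks run concurrently; map() yields results in input order.
    with ThreadPoolExecutor(max_workers=3) as pool:
        results = list(pool.map(lambda task: call_model(worker, task), subtasks))
    return plan, results


# Hypothetical subtasks; in practice they would come from the plan itself.
plan, results = run_team("fix login bug", ["patch handler", "add test", "update docs"])
print(plan)        # [opus] plan: fix login bug
print(results[0])  # [sonnet] patch handler
```

This shape assumes the subtasks are independent; tasks that edit the same files would need to be ordered or isolated from each other.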
