Multiple dates

Claude Code: Foundations

New to Claude Code? You’re in the right place.

Join Anthropic’s Claude Code specialist team for a hands-on introduction to Claude Code, the agentic coding tool that lives in your terminal and your repo. In one hour, we’ll go from a cold install to a fixed bug, teach Claude the rules of your codebase, and show how teams scale a single agent into a fleet. Expect live demos throughout, all run against a real service.

What you’ll learn

  • What Claude Code is and how to hand it your first task: installing the CLI, pointing it at a real repo, running the agentic loop (read, plan, act, observe) on a live bug, and using plan mode to review the strategy before Claude executes it.

  • How to teach Claude Code the way your codebase works: using CLAUDE.md as the project briefing, managing context with /init and /clear, and encoding your team’s standards and best practices in skills, plugins, and sub-agents.

  • How to scale from one agent to a fleet: connecting to your existing systems via MCP (Jira, GitHub, internal databases), choosing the right model for the job (Opus for planning, Sonnet for daily execution), and moving from solo one-off tasks to parallel agent teams as your needs grow.
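
Much of the project setup covered above lives in ordinary files in your repo. The sketch below writes a CLAUDE.md briefing, a planning sub-agent set to Opus, and an MCP server entry. It assumes the .claude/agents/ and .mcp.json locations and the field names shown, so check them against the current Claude Code docs. The briefing text, the planner agent, the scaffold function, and the my-jira-mcp-server command are hypothetical placeholders.

```python
import json
import tempfile
from pathlib import Path

# Hypothetical project briefing; replace with your team's real rules.
BRIEFING = """# Project briefing
- Run the test suite before every commit.
- Keep pull requests small and focused.
"""

# Hypothetical sub-agent; the frontmatter fields are assumed from the docs.
PLANNER = """---
name: planner
description: Drafts an implementation plan before any code changes.
model: opus
---
Read the relevant files and propose a step-by-step plan. Do not edit code.
"""

# Assumed MCP config shape; the command is a placeholder, not a real package.
MCP_CONFIG = {
    "mcpServers": {"jira": {"command": "my-jira-mcp-server", "args": []}}
}


def scaffold(root: Path) -> list[str]:
    """Write the three files under root and return their relative paths."""
    contents = {
        "CLAUDE.md": BRIEFING,
        ".claude/agents/planner.md": PLANNER,
        ".mcp.json": json.dumps(MCP_CONFIG, indent=2) + "\n",
    }
    for relative, text in contents.items():
        path = root / relative
        path.parent.mkdir(parents=True, exist_ok=True)  # Create missing dirs.
        path.write_text(text, encoding="utf-8")
    return sorted(contents)


if __name__ == "__main__":
    # Write to a temporary directory so no real repo is modified.
    with tempfile.TemporaryDirectory() as tmp:
        print(scaffold(Path(tmp)))
```

Keeping these files in version control is one way to give everyone on the team the same briefing, agents, and integrations.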
