On demand

Claude Code in an Hour: A Developer's Intro

Claude Code lets you delegate real coding work directly from your terminal: it explores codebases, writes and runs tests, fixes bugs, and commits code, all while keeping you in control at every step.

This hands-on session is built for developers who are comfortable in a terminal and have some coding experience but are new to Claude Code. No AI expertise is required; just bring a codebase you care about.

We'll walk through how Claude Code works under the hood and watch it tackle a real development task end to end in a live demo. You'll leave with everything you need to start using it today.

Featured speakers

  • Harry Liu

    Applied AI @ Anthropic

  • Emily Gray

    GTM @ Anthropic

  • Ali Shazal

    Applied AI @ Anthropic

What you’ll learn

  • How Claude Code went from autocomplete to autonomous agent, and what that means for your daily workflow

  • How to get Claude Code installed and running in minutes, and how to give it the right context from day one

  • How CLAUDE.md, smart prompting, and structured workflows help you build a persistent, project-aware setup

  • How a complete task plays out in a live demo: exploring code, debugging, testing, and shipping a commit
