On demand

Claude Code for Healthcare: How Physicians Build with AI

Healthcare workers are using Claude Code to build tools for patient care. See what they've made, and get your questions answered by Anthropic's Claude Code team.

The capabilities that make Claude Code effective for software development also map well to clinical and scientific workflows. Discover how healthcare professionals like Dr. Graham Walker and Dr. Michał Nedoszytko are using Claude Code (and the newer Claude Cowork) to build clinical applications without extensive coding backgrounds. You’ll walk away with insights and concrete examples to help you start building today.

Featured speakers

  • Graham Walker, MD

    Emergency Medicine Physician, Co-founder of MDCalc & Offcall

  • Michał Nedoszytko, MD, PhD

    Cardiologist @ Cliniques de l’Europe, Claude Code Hackathon Winner

  • Daisy Hollman

    Claude Code Team @ Anthropic

What you’ll learn

  • Live demos of physician-built solutions: See what practitioners have built with Claude Code, including the clinical and administrative problems they're solving

  • Safety and verification in clinical contexts: Learn how physicians approach auditability, compliance, and output traceability when building with Claude Code

  • Open Q&A with Anthropic's Claude Code team: Get your technical questions answered about applying Claude Code in healthcare environments
