Multiple dates

Claude Code, Level 1: From Ticket to Pull Request

Take a ticket to a reviewed pull request in 90 minutes.

In this free 90-minute virtual workshop from Anthropic, you'll use Claude Code on a real codebase, not a to-do app: you'll work a real ticket in a fintech merchant console you've never seen. One topic at a time, you'll learn the habits that make Claude Code effective on any codebase: set the context first with a CLAUDE.md, manage your context window, plan before you build, turn work you repeat into a skill, and let subagents and hooks check the result. Claude Code experts will be on the call to answer questions and unblock you.

What you'll do

  • Set the context first: clone the repo, have Claude Code map it, then set up a CLAUDE.md with your team's standards
  • Manage your context: see what fills the context window, and pick the right model and effort for the work
  • Plan, then build: agree on the change in plan mode, then let Claude Code build it and run the tests
  • Write your first skill: teach Claude Code your team's pull request format and open the pull request with it
  • Put checks in place: run /code-review, build a subagent that reviews against your standards, and add a hook that blocks a bad push
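
For a sense of the last step, here is a minimal sketch of a hook that blocks a bad push, not the workshop's own version. It assumes a Claude Code PreToolUse hook matched to the Bash tool, which receives the pending call as JSON on stdin and blocks it by exiting with code 2. The definition of "bad" (a force push, or a push that names main or master), the function names and the --hook flag are all hypothetical choices for illustration.

```python
import json
import shlex
import sys
from typing import Iterator, List, Optional

# Assumption: these branches and flags define a "bad push" for this sketch.
PROTECTED_BRANCHES = {"main", "master"}
FORCE_FLAGS = {"-f", "--force"}
SEPARATORS = {"&&", "||", ";", "|", "&"}


def split_commands(line: str) -> Iterator[List[str]]:
    """Hypothetical helper: yield the words of each command in a shell line."""
    lexer = shlex.shlex(line, posix=True, punctuation_chars=True)
    lexer.whitespace_split = True
    current: List[str] = []
    for token in lexer:
        if token in SEPARATORS:
            yield current
            current = []
        else:
            current.append(token)
    yield current


def block_reason(line: str) -> Optional[str]:
    """Hypothetical helper: return why a push is blocked, or None to allow it."""
    for words in split_commands(line):
        if words[:2] != ["git", "push"]:
            continue
        for arg in words[2:]:
            # A leading "+" on a refspec also forces the update.
            if arg in FORCE_FLAGS or arg.startswith("+"):
                return "Force pushes are not allowed."
            # In a "src:dst" refspec, the destination is the last part.
            destination = arg.split(":")[-1].removeprefix("refs/heads/")
            if destination in PROTECTED_BRANCHES:
                return f"Open a pull request instead of pushing to {destination}."
    return None


def main() -> int:
    # Assumption: the shell command arrives in tool_input.command.
    event = json.load(sys.stdin)
    reason = block_reason(event.get("tool_input", {}).get("command", ""))
    if reason is None:
        return 0
    print(reason, file=sys.stderr)  # The explanation goes to stderr.
    return 2  # Assumption: exit code 2 blocks the tool call.


# Hypothetical flag: stdin is read only when the script is run with --hook.
if __name__ == "__main__" and "--hook" in sys.argv[1:]:
    sys.exit(main())
```

The sketch only inspects the command text, so it misses cases such as a bare git push run while main is checked out. Treat it as a first check alongside branch protection on the server, not a replacement for it.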

Who should attend

  • Software engineers, tech leads, engineering managers and directors across platform, product, infrastructure and developer experience
  • Engineers who ship in codebases they didn't write
  • Anyone new to Claude Code, or who has only used Claude in chat for coding questions

What you'll learn

You'll leave with:

  • A ticket taken from first read to a reviewed pull request with Claude Code
  • A CLAUDE.md and a skill you wrote yourself
  • A review subagent and a hook that blocks a bad push
  • The first thing to run on your own repo right after the session, and a clear path to Level 2
