Multiple dates

Claude Code, Level 2: From One Change to Whole Projects

Delegate the project, not the task.

At Level 1 you took one ticket to a reviewed pull request. In this free 90-minute virtual workshop from Anthropic, you’ll hand Claude Code a whole project of your own. It’s built for technical individual contributors and leaders across engineering, IT, data, AI and product. You’ll turn a goal into a spec, have Claude Code write the tests first and build until they pass, split the work across subagents, review every pull request automatically, and put recurring work on a schedule so the results are waiting for you when you log on. Claude Code experts are on the call to answer questions and unblock you.

What you’ll do

  • Spec the whole project: Claude Code interviews you and turns your goal into a spec, split into pieces, each with acceptance criteria
  • Tests first, then hand it off: have Claude Code write the failing tests from the spec, then build until they pass, with fewer stops for approval
  • Split the work: run the pieces in parallel with subagents, then bring them back together
  • Review every pull request: write a REVIEW.md and set up automated code review in GitHub, so every pull request gets reviewed, not just yours
  • Have it done before you log on: put recurring work on a schedule, so Claude Code triages new issues overnight and opens draft pull requests for the small ones
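To make the first two steps concrete, here is a minimal sketch of how one piece of a spec might turn into tests and then code. It is not workshop material: the piece, its acceptance criteria, the two-hour threshold, the "blocked" label and the names Issue and is_small are all hypothetical, chosen only to show each criterion mapping to a test.

```python
from dataclasses import dataclass, field

# Hypothetical spec piece: "Flag small issues for a draft pull request."
# Acceptance criteria (assumptions for illustration only):
#   1. An issue estimated at 2 hours or less is small.
#   2. An issue estimated above 2 hours is not small.
#   3. An issue labeled "blocked" is never small.


@dataclass
class Issue:
    """Hypothetical issue record."""
    estimate_hours: float
    labels: set = field(default_factory=set)


# Written first: one test per criterion. They fail until is_small exists.
def test_short_issue_is_small():
    assert is_small(Issue(estimate_hours=2))


def test_long_issue_is_not_small():
    assert not is_small(Issue(estimate_hours=3))


def test_blocked_issue_is_never_small():
    assert not is_small(Issue(estimate_hours=1, labels={"blocked"}))


# Written second: just enough code to make the tests pass.
def is_small(issue):
    return issue.estimate_hours <= 2 and "blocked" not in issue.labels


if __name__ == "__main__":
    test_short_issue_is_small()
    test_long_issue_is_not_small()
    test_blocked_issue_is_never_small()
    print("All acceptance criteria met")
```

Because each criterion has its own test, "done" becomes something that can be checked rather than judged, which is what makes fewer stops for approval reasonable.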

Who should attend

  • You’re a technical individual contributor or leader (engineer, data scientist, engineering manager, director or CTO) in engineering, IT and infrastructure, data, AI or product
  • You’ve finished Claude Code, Level 1, or you already use Claude Code hands-on
  • You’ve had early wins with Claude Code and are ready to hand it whole projects

Before you come

  • Know the basics: be comfortable with what Level 1 covers (CLAUDE.md, plan mode, skills, subagents, hooks and /code-review), either from Level 1 or from your own use
  • Set up your laptop: install Claude Code and sign in with any paid Claude plan (use your company’s if you have one), and install git and Node
  • Check your GitHub access: you’ll need an account that can add a GitHub Action to a repo
  • Run your first prompt before the session starts, so you’re ready to build from the first minute
  • Bring one engineering project you’d like to hand off: work in your own repo if your company allows it, or use our practice repo if it doesn’t, so no company code is needed
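If you want a quick check of the laptop setup, a small script like this one may help. It is an unofficial sketch that assumes you have Python available and that the three tools are on your PATH as claude, git and node; the helper name missing_commands is hypothetical.

```python
import shutil

# Assumption: these are the command names for Claude Code, git and Node.
REQUIRED_COMMANDS = ["claude", "git", "node"]


def missing_commands(commands):
    """Hypothetical helper: return the commands not found on PATH."""
    return [name for name in commands if shutil.which(name) is None]


if __name__ == "__main__":
    missing = missing_commands(REQUIRED_COMMANDS)
    if missing:
        print("Not found on PATH:", ", ".join(missing))
    else:
        print("All commands found")
```

This only confirms the commands can be found. It doesn’t check your sign-in or your GitHub permissions, so still run a first prompt yourself.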

The workshop is free, but you’ll need a paid Claude plan (any tier) to follow along. Register to save your spot, and we’ll send you the link to join.

What you’ll learn

By attending, you’ll leave with:

  • Your own project specced, with its first piece built, tested and in a reviewed pull request
  • A REVIEW.md and automated code review on every pull request
  • A scheduled run that has work waiting for you each morning
  • Your next project to hand off and one measure to track for 30 days
