On demand

Claude Code Live: Origin story, live demos, & best practices

Join the creators of Claude Code for a behind-the-scenes look at Anthropic’s first AI agent. In this technical session, you’ll hear directly from them about how Claude Code was developed and the challenges they overcame. We’ll also demo Claude Code in action, showcasing best practices for bringing it into existing workflows and using it in real codebases.

Featured speakers

  • Cat Wu

    Head of Product, Claude Code @ Anthropic

  • Boris Cherny

    Head of Claude Code @ Anthropic

  • Cal Rueb

    Member of Technical Staff @ Anthropic

What you’ll learn

  • The origin story and development process behind Claude Code

  • Best practices for integrating Claude Code into existing development workflows

  • How Claude Code works with real-world codebases, shown in a live demonstration
