On demand

Maximizing Value from Claude Code

The same completed task can cost two very different amounts depending on how you use Claude Code.

In this talk, we'll walk through where a Claude Code session's tokens actually go: what sets the price of a token, what determines how many you send, and the handful of habits and settings that separate an efficient session from a wasteful one.
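
To make those two factors concrete, here is a minimal sketch of a session's cost as price per token times tokens sent. It assumes every turn re-sends the full history at the full input price, with no caching. The function name session_cost and the token counts are hypothetical, chosen only for illustration; the prices are Claude Sonnet 5.6's list prices.

```python
def session_cost(turns, input_price, output_price, startup_tokens=0):
    """Estimate session cost in dollars (hypothetical helper, no caching).

    turns: list of (new_input_tokens, output_tokens) pairs.
    Prices are in dollars per million tokens.
    """
    history = startup_tokens  # context loaded before the first message
    total = 0.0
    for new_input, output in turns:
        history += new_input
        # Assumption: the whole history is billed as input on every turn.
        total += history * input_price + output * output_price
        history += output  # the reply joins the history for the next turn
    return total / 1_000_000


# Hypothetical token counts; Claude Sonnet 5.6 list prices ($2 input, $10 output).
turns = [(2_000, 500)] * 10
lean = session_cost(turns, 2.0, 10.0, startup_tokens=5_000)
heavy = session_cost(turns, 2.0, 10.0, startup_tokens=30_000)
print(f"lean: ${lean:.3f}")    # lean: $0.415
print(f"heavy: ${heavy:.3f}")  # heavy: $0.915
```

Under these assumptions, the same ten turns cost more than twice as much when the session starts with 25,000 extra tokens, because those tokens are billed again on every turn.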

Featured speaker

  • Lydia Hallie

    Member of Technical Staff @ Anthropic

What you’ll learn

  • How to pick the right model and effort level. Learn a simple heuristic for each dial: if the model didn't know enough, choose a larger model; if it didn't try hard enough, raise the effort.

  • How to cut the cost of long sessions. Learn when to use /clear, /compact, and /rewind so you never pay to re-send the history of a finished task.

  • How to get the most out of prompt caching. Identify which changes break the cache (model, effort, fast mode) and the right moments to make them, so your history stays billed at a tenth of the input price.

  • How to keep your context lean. Quiet noisy commands and hand high-output jobs to subagents so only the answer comes back to your main session.

  • How to stop paying for startup context you don't use. Learn the ten-minute cleanup that pays off in every later session: run /context to see what CLAUDE.md and MCP servers add to every turn, then cut what doesn't belong.
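
The points above about clearing and caching interact, and a rough model suggests why timing matters. The sketch below bills cached history at a tenth of the input price and everything else as a 5-minute cache write, at 1.25x the input price. It assumes that a cache-breaking change discards the whole cache; output tokens are ignored. The function name input_cost, the event labels, the price, and the token counts are all hypothetical.

```python
CACHE_READ_RATE = 0.1    # cached history costs a tenth of the input price
CACHE_WRITE_RATE = 1.25  # a 5-minute cache write costs 1.25x the input price


def input_cost(events, startup_tokens, price):
    """Estimate input cost in dollars (hypothetical helper).

    events: ints are tokens added by one turn; "clear" and "switch" are
    hypothetical labels. price is in dollars per million input tokens.
    """
    context = startup_tokens  # tokens sent with the next request
    cached = 0                # prefix of the context already in the cache
    total = 0.0
    for event in events:
        if event == "clear":
            # History is dropped; the cached prefix can't exceed the context.
            context = startup_tokens
            cached = min(cached, context)
        elif event == "switch":
            # Assumption: a model, effort, or fast mode change empties the cache.
            cached = 0
        else:
            context += event
            # Uncached tokens are billed as 5-minute cache writes.
            total += (cached * CACHE_READ_RATE + (context - cached) * CACHE_WRITE_RATE) * price
            cached = context
    return total / 1_000_000


# Hypothetical workload: two tasks of five turns each.
task = [4_000] * 5
switch_only = input_cost(task + ["switch"] + task, 10_000, 2.0)
clear_then_switch = input_cost(task + ["clear", "switch"] + task, 10_000, 2.0)
print(f"{switch_only:.3f}")        # 0.248
print(f"{clear_then_switch:.3f}")  # 0.182
```

In this toy model, a cache-breaking change is cheapest right after a clear, when only the startup context has to be re-sent at the cache-write price rather than the whole finished task.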
