On demand

Claude Code for Service Delivery: Learn from Boris Cherny, Head of Claude Code

Join Boris Cherny, the inventor of Claude Code, for a session dedicated to professional services delivery teams.

See live demonstrations of Claude Code powering real modernization workflows, including COBOL-to-cloud migrations that compress months of work into weeks.

There’s also dedicated time for Q&A with Boris, so you can hear the latest on Claude Code directly from its inventor.

Featured speakers

  • Boris Cherny

    Head of Claude Code @ Anthropic

  • Janak Sevak

    Applied AI @ Anthropic

  • Katey Gama

    GTM, Industries @ Anthropic

What you’ll learn

  • How the best delivery teams are using Claude Code to transform client outcomes

  • How to deliver full legacy modernizations with Claude Code

  • How Claude Code’s approach to complex, long-horizon migrations differs from that of other tools
