Multiple dates

Claude Code: Advanced

Multiple sessions available. Choose your preferred date and time on the form.

You already use Claude Code every day. This session turns you into the person your team asks, "How did you do that?" In 90 hands-on minutes with Anthropic's Claude Code specialists, we go deep on the two skills that separate casual users from power users: engineering the context Claude works with, and multiplying yourself through agent orchestration (subagents, parallel sessions, and agents that finish long-running work while you're in a meeting). You'll work in a real codebase the whole time and leave with configurations you can commit to your repos that same afternoon.

What you’ll learn

  • Context that compounds: CLAUDE.md done right (including nested, per-directory memory), Plan Mode for high-stakes changes, and skills that turn your team's tribal knowledge into something Claude just knows.

  • Claude wired into your world: MCP servers for the tools and data Claude can't see from the filesystem, plus the plugins and GitHub app worth installing on day one.

  • Guardrails you can trust: permission modes and hooks that enforce your rules deterministically, so you can give Claude more autonomy without holding your breath.

  • Agent orchestration: subagents, custom agents, parallel sessions with git worktrees, and loops for long-running work, plus the judgment to know which one to reach for and when.
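
For a taste of what a deterministic guardrail can look like, here is a minimal sketch of a hook that refuses edits to protected files. It is an illustration, not material from the session. It assumes the hook runs before a tool call, receives JSON on stdin with `tool_name` and `tool_input.file_path` fields, and blocks the call by exiting with code 2; check these details against the current hooks documentation. The `run_hook` function, the `--hook` flag, and the protected file names are hypothetical.

```python
import io
import json
import sys
from pathlib import PurePath

# Hypothetical policy: file names Claude must never modify.
PROTECTED_NAMES = {".env", "package-lock.json"}
# Assumption: the file-editing tools appear under these names in the payload.
EDIT_TOOLS = {"Edit", "Write"}


def run_hook(stdin, stderr) -> int:
    """Read one hook event and return an exit code (assumed: 0 allows, 2 blocks)."""
    event = json.load(stdin)
    if event.get("tool_name") not in EDIT_TOOLS:
        return 0  # Not one of the edit tools, so this rule does not apply.
    # Assumption: the target path lives at tool_input.file_path.
    path = event.get("tool_input", {}).get("file_path", "")
    if PurePath(path).name in PROTECTED_NAMES:
        print(f"Blocked: {path} is protected.", file=stderr)
        return 2
    return 0


if __name__ == "__main__":
    if "--hook" in sys.argv[1:]:  # Hypothetical flag for running as a real hook.
        sys.exit(run_hook(sys.stdin, sys.stderr))
    # Without the flag, run the rule against a sample event.
    sample = {"tool_name": "Edit", "tool_input": {"file_path": "app/.env"}}
    print(run_hook(io.StringIO(json.dumps(sample)), sys.stderr))  # prints 2
```

Because the rule is ordinary code rather than an instruction in a prompt, the same event always gets the same answer. This sketch only inspects the edit tools, so a shell command that writes to the same file would need its own rule.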
