On demand

Claude Corps Cohort 2: How to Become a Host Organization

A lot has changed since you applied to host Claude Corps fellows, and we want you to be ready for the next steps. Join Anthropic, CodePath and Social Finance for a live walkthrough of the Cohort 2 timeline, the revised intake interview process that opens October 12, how selection and matching work, and what the agreements and grants involve. The walkthrough is offered in two sessions that cover the same content, and everyone who registers gets the recording.

Featured speakers

  • Christian McIntire

    Customer Success, Anthropic

  • Chris Coleman

    Chief Product Officer, CodePath

  • Jake Edwards

    Managing Director, Impact Investments, Social Finance

What you’ll learn

  • The Claude Corps journey: the Cohort 2 timeline, from intake in October to Basecamp and your fellow's start in late February 2027

  • The revised intake interview: who should complete it, what it covers, and how to prepare (opens October 12, due October 23)

  • Selection and matching: how and when decisions are made, and how your organization will meet and be matched with fellows

  • Contracts and grants: what host organizations sign with CodePath and Social Finance, and when

  • Open Q&A: bring your questions about hosting, intake, matching and contracts
