On demand

Claude Corps: How to Become a Host Organization

Many nonprofits want to do more with AI, but not all have the resources or support to realize its benefits on their own. Claude Corps places AI-trained, early-career fellows inside mission-driven organizations for a fully funded 12-month fellowship. The goal is to amplify the work nonprofits are already doing and to equip the next generation of talent to put AI to work for the greater good. Anthropic funds and manages the program in partnership with CodePath, which serves as the employer of record for fellows.

Join us for a live walkthrough of what hosting a fellow looks like. We will cover what Anthropic and CodePath will provide to host organizations, what we ask of them in return, and how to apply, followed by Q&A.

What you’ll learn

  • What Claude Corps is: How the program embeds early-career, AI-trained fellows inside nonprofit organizations for 12 months of full-time, in-person work on real projects

  • Why Anthropic is doing this: How Claude Corps fits into our broader commitment to extend AI’s benefits beyond the tech sector, and why we’re partnering with CodePath and Social Finance to run it

  • What we’ll provide: A walkthrough of what hosts receive, including fully funded fellows, a $10,000 implementation grant, Claude licenses and API credits, dedicated Anthropic office hours, and two in-person convenings

  • What we ask of you: What it takes to be a great host, including naming a supervisor for your fellow, providing systems access, joining the host community of practice, and developing a plan for sustaining the work beyond the fellowship year

  • Open Q&A: Bring your questions about hosting, projects, and the application process
