On demand

Claude Cowork in an Hour: Where do I start?

You've heard what Claude Cowork can do. Maybe you've even opened it. And then, nothing. Not because it's hard to use, but because "it can do anything" is surprisingly hard to act on when you've got forty things due and no idea which one to hand over first.

This is the session for that moment. We'll run a few tasks from start to finish. You'll see the difference between a prompt that gets you something usable and one that hands the work right back to you. And you'll leave with a simple way to look at your own to-do list and decide what goes to Claude Cowork next. By the end of the hour, you'll know how to run your first real task and exactly where to go from there.

No prerequisites. No setup. Just the answer to the question in the title.

Who it's for

Anyone who has access to Claude Cowork and isn't sure what to do with it yet: individual contributors, team leads, and people rolling it out to their department. If you're past "what is this?" and stuck on "what now?", this is your hour.

Featured speakers

  • Matt Piccolella

    Product @ Anthropic

  • Amelia Pedone

    Customer Success @ Anthropic

What you’ll learn

  • A few tasks worth handing off today, plus the pattern that makes a task a good fit, so you can spot the next ones on your own

  • What a good ask looks like, and the small details that turn "here's a rough start" into "here's the thing, done"

  • How to give Claude access to your actual work (Drive, email, Slack) so it's working from real context instead of guessing

  • A quick framework for picking your next task: what's worth handing off, what's faster to do yourself, and how to tell the difference before you start

  • The one question to ask yourself before you start any task, so Claude Cowork becomes your default instead of an afterthought
