Oct 20, 2026 — 9:00 AM PT

Claude for Financial Advisors: Your Cowork Security and Compliance Questions, Answered

Your advisors want to use Claude for Financial Advisors. Before you turn on Cowork and connect it to your CRM, custodian and portfolio systems, you need to know exactly how client data is handled, what your admins control and how the product fits your compliance obligations. After our launch webinar, we compiled the security and compliance questions that wealth management firms asked us most often. In this session, Anthropic’s Dor Fledel answers them one by one, then takes your questions live.

Featured speakers

  • Dor Fledel

    Product @ Anthropic

What you’ll learn

  • How client data and PII are handled in Cowork and through connectors, including retention, model training and Anthropic’s access to your data

  • Which admin controls are available for connectors and plugins: read vs. write access, permissions and how to revoke them

  • What audit, logging and supervision options are available today

  • How protections differ by plan, and what documentation is available for your vendor diligence review
