On demand

Claude for Business Development Representatives

See the Claude Cowork workflows Anthropic's business development team runs every week. John Albert and Taylre Duarte will walk through how they took an inbox that had grown from 50 emails a day to hundreds and set it up to draft replies automatically, ready for rep sign-off. Then they'll show the overnight sweep that checks accounts for warm signals like hiring intent and funding news, so the team already knows where to focus.

Featured speakers

  • John Albert

    Sales Development @ Anthropic

  • Taylre Duarte

    Head of Global Sales Development @ Anthropic

What you’ll learn

  • How to get started. Set up Claude Cowork with the connectors and skills your business development workflows need.

  • Two workflows, built live. The first takes an inbox that grew from 50 emails a day to hundreds and drafts replies automatically, in your tone and format, ready for your sign-off. The second runs overnight across every account, pulling hiring intent, funding news, and other warm signals so your business development representatives (BDRs) start the day knowing exactly where to focus.

  • How to create a repeatable workflow for your team. Replace hours of manual account research with an outreach-ready process your team can build using the same connectors and skills.
