On demand

Advancing Claude for Financial Services

Join us for an exclusive look at how leading financial services institutions are transforming their operations with Claude. See live demonstrations of real-time market intelligence, native Excel workflows, and autonomous execution capabilities, and hear directly from industry leaders about how they’re driving AI transformation at scale.

Whether you’re evaluating AI for your team or scaling existing deployments, you’ll leave with practical insights into achieving measurable outcomes in deal execution, investment analysis, risk management, and operational efficiency.

Featured speakers

  • Cristina Pieretti

    GM & Head of Digital Content & Innovation @ Moody’s

  • Endri Mani

    Managing Director & Head of Commercial Innovation @ RBC Capital Markets

  • Andrew Leventhal

    Principal, Applied AI @ The Carlyle Group

  • Josh Street

    Chief Information Officer @ Amwins

  • Nicholas Lin

    Head of Product for Financial Services @ Anthropic

  • Eleanor Dorfman

    Head of Industries @ Anthropic

What you’ll learn

  • Gain firsthand perspectives from Anthropic's leadership on the future of AI in financial services

  • Learn from executives at leading financial institutions and Anthropic partners as they share their AI adoption experiences

  • See Claude’s specialized financial intelligence and capabilities in action on real challenges that teams across the industry face
