On demand

Claude for Financial Services: Putting agents to work

A practitioner’s session on Claude’s capabilities for financial services. We’ll show Claude taking on the analyst- and operations-grade work that fills your day, then walk through how to deploy an agent on common workflows, connected to the data and tools you already use.

What you’ll learn

  • How Claude agents handle representative financial services workflows (deal-side and operations), shown in a working demo run end to end on the documents and data those workflows actually use

  • How to scope an agent to a specific role on your team: choosing the first workflow, connecting the right tools and data, and defining where it hands work back to you

  • What it takes to deploy an agent in a financial services environment: access, controls, oversight, and the deployment patterns we’ve seen move a first agent into daily use quickly
