On demand

Claude for Investing Teams

Investing runs on documents: CIMs, data rooms, filings, models, memos, LP letters. This session shows investment professionals at private-markets firms how Claude handles that work in practice, across the workflows deal teams run every day. We'll give live walkthroughs of deal screening, diligence, portfolio monitoring, and reporting using Claude Cowork and the Office Agents for Excel, PowerPoint, Word, and Outlook. We'll also share proven best practices for rolling Claude out to investment teams at firms like Apollo.

Who is this for? Deal teams, analysts, portfolio operations, and IR professionals at private-markets firms. Whether you're just getting started with Claude or looking to scale it across your team, you'll leave with a concrete picture of what works and where to begin.

Featured speakers

  • Peter Nolan

    Head of Asset & Wealth Management @ Anthropic

  • Jonathan Kim

    Asset & Wealth Management GTM @ Anthropic

  • Victoria Yeow

    Private Equity Principal @ Apollo

What you’ll learn

  • How Claude works within and across Excel, PowerPoint, Word, and Outlook on use cases such as deal screening, moving from diligence to investment committee (IC), portfolio monitoring, reporting, and LP communications

  • How to encode your screening criteria and memo formats once so the whole team gets the same output

  • Real demos and adoption best practices from firms such as Apollo
