On demand

Claude for Legal teams

Watch Claude Cowork tackle the legal work that eats up your week. We'll show how in-house teams and firms are using Cowork for contract review, drafting, and day-to-day document work, and we'll take your questions on what a rollout actually looks like.

Featured speakers

  • Maggie Russo

    Applied AI @ Anthropic

  • Mark Pike

    Legal Counsel @ Anthropic

  • Grace Stewart

    GTM @ Anthropic

What you’ll learn

  • A hands-on demo of Cowork working through real legal documents: redlining, extraction, comparison, and drafting

  • Where Cowork fits in a legal workflow: handling first-pass review so your team's time goes to the judgment calls that actually need a lawyer

  • Practical answers to the security, data privacy, and rollout questions your IT team and general counsel (GC) are going to raise
