On demand

Claude for Life Sciences: Accelerating Discovery from Hypothesis to Breakthrough

Join us for an exclusive look at how leading pharmaceutical companies and research institutions are transforming their R&D operations with Claude. See live demonstrations of its hypothesis generation, protocol optimization, and bioinformatics analysis capabilities, and hear directly from life sciences industry leaders about how they're driving AI transformation at scale.

Whether you're evaluating AI for your research teams or scaling existing deployments, you'll leave with practical insights into achieving measurable results in drug discovery, experimental design, literature analysis, and overall research efficiency.

Featured speakers

  • Ashu Singhal

    Co-Founder and President @ Benchling

  • Cyril Zaidan

    AI Product Lead @ Sanofi

  • Sarah Nam

    VP, AI Strategy and Partnerships @ AbbVie

  • Waheed Jowiya

    Digitalisation Strategy Director @ Novo Nordisk

  • Scott Ogden

    Head of AI Labs @ Genmab

  • Jonah Cool

    Head of Life Sciences Partnerships @ Anthropic

  • Eric Kauderer-Abrams

    Head of Life Sciences @ Anthropic

What you’ll learn

  • Gain firsthand perspectives from Anthropic's leadership on the future of AI in life sciences research

  • Learn from executives at leading pharmaceutical companies and Anthropic partners as they share their experiences adopting AI

  • See Claude's specialized life sciences capabilities in action on real challenges that research teams face across the industry
