On demand

Claude for Marketing Ops and Analytics

Two members of Anthropic's marketing team, Ian Chan and Annabel Custer, will show the Claude Cowork workflows they run every week. First, they'll explain how they rebuilt a weekly metrics report that used to take two days and now takes two hours. Then they'll walk you through the campaign ops intake process and show an example of a fully automated webinar build that completes steps across multiple systems.

Featured speakers

  • Annabel Custer

    Campaign Operations @ Anthropic

  • Ian Chan

    Marketing Operations & Analytics @ Anthropic

What you’ll learn

  • How to get started: setting up Claude Cowork with the connectors and skills your marketing ops workflows need.

  • How to build two workflows: a weekly metrics report that used to take two days to put together and now takes two hours, and a fully automated campaign intake process featuring a webinar build that uses systems like Slack, Salesforce, HubSpot, and Goldcast.

  • How to turn your reports into shareable dashboards and follow-up tasks your team can act on.
