On demand

Claude for Nonprofits: A Staff Guide to Making Claude Useful on Day One

Most nonprofit staff use Claude the same way: open a chat, paste something in, get a decent but generic answer, and go back to doing the work by hand. The problem isn’t you. The work that matters lives in your files, your donor records and your colleagues’ heads, and Claude can’t see any of it yet.

This 45-minute session for staff is built to be useful the same day. Bring the piece that’s due (for most people right now, the year-end appeal). We work from a made-up nonprofit’s data, and you do the first step alongside us: showing Claude where your things live and how your organization writes. You see what changes when you connect the tool your work lives in, and how the Claude for Nonprofits skills already in your account take that piece from plan to a draft in your voice.

You leave with one piece to send this week, one thing to do again next week, a clear sense of what your AI use policy lets you put in, and a short note for whoever manages your account. The session covers both Team and Enterprise and labels which is which.

Can’t make it live? Register and we’ll send the recording.

Featured speakers

  • Maria Wang-Faulkner

    Partner Success Manager, Beneficial Deployments @ Anthropic

What you’ll learn

  • How to tell Claude once where your things live and how your organization writes, so the next draft starts from your context instead of a blank page, and what memory does and doesn’t keep.

  • What changes once the tool your work lives in is connected, how to connect it, and what to ask your admin to switch on if you can’t connect it yet.

  • How the Claude for Nonprofits skills already in your account take the piece that’s due (in the session, a GivingTuesday appeal) from plan to a checked draft in your organization’s voice, and how the same pattern applies to a grant report or a board update.

  • What your organization’s AI use policy lets you put in, the one thing to ask your admin for, and the one thing to do again next week so the habit sticks.
