On demand

Claude for Nonprofits: An Admin’s Guide to Data Handling and AI Policy

For the admin who manages your nonprofit’s Claude settings: answer “How does Claude handle our data?” in writing, put a one-page AI use policy in place, and invite your staff with confidence.

Many teams hold off on inviting staff until someone writes down how Claude handles their data and what staff may use it for. This session covers both in a live walkthrough of the Claude Academy tutorial “Claude for Nonprofits: Data handling and your AI use policy.” At every step, we say whether it applies to the Team plan, the Enterprise plan or both.

Featured speakers

  • Maria Wang-Faulkner

    Partner Success Manager, Beneficial Deployments @ Anthropic

What you’ll learn

  • Written answers on how Claude handles your data on the Team and Enterprise plans, with links to the public pages your executive director (ED), board or counsel can check.

  • The one-page AI use policy template (what is encouraged, what is off-limits and what needs permission first) and how to get it drafted and signed in a week, starting with an easier way to gather staff input.

  • The few steps needed to roll out the policy, plus a short note to send staff when you invite them.

  • How to think about donor, client and health information, and where HIPAA readiness applies (Enterprise only).
