On demand

Claude for Nonprofits: Moving Your Workflow Beyond Chat

A live, hands-on session on what comes after chat (Projects, Skills, and Connectors), demonstrated on real nonprofit workflows so you can see exactly what changes at each step.

Chat is the fastest way to get something useful out of Claude. It’s also where most nonprofit teams stop. As a result, every conversation starts from zero, output quality depends on who writes the prompt, and the techniques your best people figure out never reach the rest of the team.

The teams getting outsized value have moved at least one workflow past chat. A Project holds your grant context so no one has to re-explain the program. A Skill codifies your best prompt so everyone gets the good version. A Connector pulls donor data straight from the source instead of relying on a pasted CSV.

This session walks through that progression live. We’ll take grant writing and run the same input through Chat, a Project, a Skill, and a Connector, pausing at each step to name what changed. Then we’ll run donor data analysis through the same steps, more quickly, to show that the pattern transfers. You’ll finish by opening Claude yourself, pasting in a prompt we give you, and finding out which of your workflows to move first.

Then we open the floor.

Featured speaker

  • Melissa Heinz

    Beneficial Deployments @ Anthropic

What you’ll learn

  • Why work done in chat doesn’t compound, and what changes the moment you add a Project, Skill, or Connector

  • How the same nonprofit workflow changes when run four ways, live, so the difference is visible rather than theoretical

  • How to use a copy-paste prompt that looks at your own Claude usage and tells you which workflow to move past chat first
