On demand

Claude for Security Leaders: Cyber 101 Virtual Workshop with Tenex

Join Anthropic and our partner Tenex for a 90-minute live session on what changed in security this year and what to do about it. This is a 101-level workshop, so you don’t need to have used Claude before. You’ll start with the big picture, then watch a live demo of Claude Security. After that, you’ll work alongside us and leave with a triage workflow you can use with your team the next day.

Who should attend

Security leaders and practitioners who are new to using Claude for security work, including:

  • Security operations and incident response
  • Application and product security
  • Cloud and infrastructure security
  • Identity and access management
  • Vulnerability management
  • Governance, risk and compliance

No coding experience is needed.

What you’ll learn

  • Where the frontier is. JJ Englert from Tenex walks through what changed this year: why an exploit that used to take weeks can now take an hour, why defense has to be a loop and not a queue, and where your team’s judgment still matters most.

  • How Claude Security works. See how Claude Security finds a vulnerability, checks that it’s real and tracks it until it’s fixed, then watch a demo of the Claude Security plugin.

  • Where to start. Why you should begin with one important app you can fix fast, and which questions decide the finding that goes first.

  • How to triage a week of findings, hands-on. Work with Claude to sort a realistic week of security findings, rank what matters and decide who fixes what. Our team will be live in the chat to help. All practice data is fictional.

  • What to take home. The triage skill and prompts from the session, ready to use with your team, and a clear first step.
