Multiple dates

Claude for Security Leaders, Level 2: From Findings to Fixes at Scale

Run security with Claude, not just a scan.

At Level 1 you took one flaw from scan to draft fix. In this free 90-minute virtual workshop from Anthropic, built for security individual contributors and leaders, you’ll hand Claude a bigger project: put a threat model to work, burn down a realistic scanner backlog, fix findings with tests and pull requests, and hunt down every other place the same flaw lives. Everything runs as a guided browser simulation of the Claude Security plugin (beta) on a practice app, so there’s nothing to install.

What you’ll do

  • Make the threat model drive the scan: start from a threat model for the practice app, correct what it gets wrong about trust, and watch a demo of what a rescan changes
  • Burn down a backlog: check a scanner backlog against the code, group repeats by root cause, rank what matters using your threat model, and assign owners
  • Fix with proof: get a failing test, a drafted patch that a separate agent reviews, and a pull request a person approves
  • Hunt the variants: turn a finding into a Semgrep rule, then see Claude search the whole app for every other place the same flaw lives and rank what it finds
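For a feel of the backlog step before you join, here is a minimal sketch of checking, grouping, ranking and assigning findings. It is an illustration only, not workshop material or how the plugin works: the Finding fields, the exposure weights standing in for a threat model, the path-to-owner map, the severity-times-exposure score and the sample findings are all hypothetical.

```python
from collections import defaultdict
from dataclasses import dataclass

# Assumption: hypothetical weights standing in for a threat model's trust levels.
EXPOSURE = {"internet": 3, "partner": 2, "internal": 1}
# Assumption: hypothetical mapping from path prefix to owning team.
OWNERS = {"api/": "api-team", "billing/": "billing-team"}


@dataclass(frozen=True)
class Finding:
    """Hypothetical shape of one scanner result."""
    path: str
    root_cause: str
    severity: int    # 1 (low) to 5 (critical)
    exposure: str    # a key of EXPOSURE
    confirmed: bool  # True if it held up when checked against the code


def owner_for(path):
    """Return the team owning the first matching path prefix."""
    for prefix, team in OWNERS.items():
        if path.startswith(prefix):
            return team
    return "unassigned"


def triage(findings):
    """Drop unconfirmed findings, group by root cause, then rank the groups."""
    groups = defaultdict(list)
    for f in findings:
        if f.confirmed:
            groups[f.root_cause].append(f)
    summary = [
        {
            "root_cause": cause,
            # Assumption: a group scores as high as its worst instance.
            "score": max(f.severity * EXPOSURE[f.exposure] for f in items),
            "count": len(items),
            "owners": sorted({owner_for(f.path) for f in items}),
        }
        for cause, items in groups.items()
    ]
    # Highest score first; more repeats break ties.
    return sorted(summary, key=lambda g: (-g["score"], -g["count"]))


# Hypothetical sample backlog.
backlog = [
    Finding("api/admin.py", "missing authorization check", 5, "internal", True),
    Finding("api/search.py", "string-built SQL", 4, "internet", True),
    Finding("billing/report.py", "string-built SQL", 4, "internal", True),
    Finding("api/legacy.py", "weak hash", 2, "internal", False),
]
ranked = triage(backlog)
for group in ranked:
    print(group)
```

In this sample, the internet-facing SQL flaw outranks a higher-severity internal finding, which is why correcting what the threat model says about trust can reorder a backlog.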

Who should attend

  • Security individual contributors and leaders (engineers, analysts, architects, managers, directors and VPs) in application and product security, security engineering, security operations, cloud and infrastructure security, or DevSecOps
  • Engineering leaders who own the security of their code
  • People who have finished Cyber Level 1 or already use Claude for security work, and who have a backlog, a scanner or a release process they want Claude to help with

What you’ll learn

By attending, you’ll leave with:

  • A threat model you can correct and reuse on every scan
  • A repeatable way to check, rank and assign a scanner backlog
  • A fix workflow that ends in a tested, reviewed pull request
  • A sample Semgrep rule to adapt for your own code, and a ranked list of every place the flaw lives in the practice app
