On demand

Claude for Work: Unlocking the power of Claude with Research and the Google Workspace integration

Join us for an exclusive look at Claude’s newest capabilities: Research and the Google Workspace integration. In this session, you’ll see how Claude transforms from a helpful assistant into a powerful collaborator that delivers insights in minutes. Product Lead Scott White will share the vision behind these features. Our Applied AI team will then demonstrate how Claude can now search across your Gmail, calendar, documents, and the web to deliver comprehensive, well-cited answers. Attendees will also get guidance on using these tools within their organizations.

Featured speakers

  • Hannah Moran

    Applied AI at Anthropic

  • Scott White

    Head of Product, Enterprise at Anthropic

What you’ll learn

  • How Claude uses Research to conduct multiple searches across your connected internal data and the web

  • How Claude analyzes emails, calendar events, and documents alongside web searches, shown in live demonstrations

  • How administrators can enable these features across your organization, with implementation guidance
