On demand

How to transform work with Claude for Excel and Claude for PowerPoint

With significant new releases such as Claude Opus 4.6, Cowork, Claude for Excel, and Claude for PowerPoint, Claude is now purpose-built for the workflows that matter most to finance analysts, consultants, and many other professionals. Now anyone can move from raw data to polished, publication-ready outputs with Claude as a strong thinking partner.

Get an exclusive first look at what’s possible, and hear directly from customers about delivering analyst-grade outputs with greater speed, precision, and quality than ever before.

Featured speakers

  • Endri Mani

    Managing Director & Head of Commercial Innovation @ RBC Capital Markets

  • Mikkel Krenchel

    SVP and Co-Head of Generative AI Business Strategy and Transformation @ D.E. Shaw

What you’ll learn

  • Learn about the latest updates that make Claude a powerful collaborator for speeding up your most important work

  • See how Claude for Excel and Claude for PowerPoint help you deliver publication-quality workbooks and slides in hours, not weeks

  • Watch how teams at leading financial firms use Claude to cut the time spent on analyst-grade modeling, formatting, and presentation work
