On demand

Claude in Microsoft Foundry: Building agents for production

Claude models are now generally available in Microsoft Foundry. This session focuses on building for production.

This webinar is for developers and architects who are past the experimentation stage and ready to move a Claude-powered agent into production on Azure. Teams can access Claude models in Microsoft Foundry through their existing Microsoft relationship, with billing, authentication, and commitment retirement (counting usage toward an existing Azure spend commitment) all handled through Azure. We'll walk through how to deploy Claude models in Microsoft Foundry, connect them to real business workflows, and apply the governance and observability controls that production systems require.

Featured speakers

  • Caroline Matthews

    Applied AI @ Anthropic

  • Keiji Kanazawa

    Principal PM @ Microsoft

What you’ll learn

  • Choose the right Claude model for your use case, performance requirements, and budget

  • Deploy models and authenticate to them quickly using Microsoft Foundry and Microsoft Azure

  • Use foundational API features, including prompt caching, extended thinking, and tool streaming, to build agents that handle real workflows

  • Apply governance, observability, and cost controls to manage production deployments at scale
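As a preview of how prompt caching, adaptive thinking, and tool streaming can fit together, here is a minimal sketch, not material from the session. It uses the Anthropic Messages API request and streaming-event shapes, with the Foundry deployment name sent as the model. The helper functions, the deployment name, the lookup_order tool, the token limit, and the sample events are hypothetical, and nothing is sent over the network.

```python
import json


def build_request(deployment, policy_text, question):
    """Hypothetical helper: return a request body without sending it."""
    return {
        "model": deployment,  # the Foundry deployment name goes here
        "max_tokens": 4096,   # illustrative cap on output tokens
        "stream": True,       # ask for incremental events
        # Adaptive thinking: thinking counts toward max_tokens.
        "thinking": {"type": "adaptive"},
        "tools": [{
            "name": "lookup_order",  # hypothetical business tool
            "description": "Fetch an order by its ID.",
            "input_schema": {
                "type": "object",
                "properties": {"order_id": {"type": "string"}},
                "required": ["order_id"],
            },
        }],
        # Prompt caching: mark the end of the stable prefix for reuse.
        "system": [{
            "type": "text",
            "text": policy_text,
            "cache_control": {"type": "ephemeral"},
        }],
        "messages": [{"role": "user", "content": question}],
    }


def collect_tool_calls(events):
    """Hypothetical helper: rebuild tool calls from streamed JSON fragments."""
    pending, calls = {}, []
    for event in events:
        kind, index = event["type"], event.get("index")
        if kind == "content_block_start":
            if event["content_block"]["type"] == "tool_use":
                pending[index] = (event["content_block"], [])
        elif kind == "content_block_delta" and index in pending:
            if event["delta"]["type"] == "input_json_delta":
                pending[index][1].append(event["delta"]["partial_json"])
        elif kind == "content_block_stop" and index in pending:
            block, parts = pending.pop(index)
            raw = "".join(parts)
            # Parse only once the block closes; an empty input means no arguments.
            calls.append({"id": block["id"], "name": block["name"],
                          "input": json.loads(raw) if raw else {}})
    return calls


# Hand-written sample events for illustration, not captured API output.
sample_events = [
    {"type": "content_block_start", "index": 1,
     "content_block": {"type": "tool_use", "id": "call_1", "name": "lookup_order"}},
    {"type": "content_block_delta", "index": 1,
     "delta": {"type": "input_json_delta", "partial_json": '{"order_id": '}},
    {"type": "content_block_delta", "index": 1,
     "delta": {"type": "input_json_delta", "partial_json": '"A-17"}'}},
    {"type": "content_block_stop", "index": 1},
]

request = build_request("my-claude-deployment", "Refund policy text.", "Where is order A-17?")
tool_calls = collect_tool_calls(sample_events)
print(tool_calls)
```

The stable content (tool definitions and system text) sits ahead of the per-request question so repeated calls can reuse it, although a prefix shorter than the model's minimum cacheable length is not cached. Tool arguments are buffered per content block because an individual fragment is usually not valid JSON by itself.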
