Nov 12, 2026 — 10:00 – 11:00 AM PT

Claude in Microsoft Foundry: control the cost, prove the value

Claude adoption in Microsoft Foundry is moving from pilots to production across entire organizations. Leaders want to know who's using Claude, what it costs, and how it's paying off. This technical session answers all three questions. It starts with the choices that lower the cost of each Claude API call, then shows how Microsoft Foundry and Claude work together to keep spend visible, predictable, and under your control.

Featured speakers

  • Amanda Wong

    Applied AI @ Anthropic

  • Aurora Santiago-Moore

    Director of Worldwide Business Strategy, Azure Digital & Application Innovation @ Microsoft

  • Alex Vieira

    Applied AI Global Black Belt @ Microsoft

What you’ll learn

  • How to lower the cost of any Claude workload in Foundry by choosing the right model, setting effort, caching prompts, and trimming instructions.

  • How far your existing Azure controls take you in managing access, setting usage limits, and gaining visibility.

  • Where the Claude apps Gateway fits alongside those controls, adding per-user identity, dollar caps, and team attribution for developer tools like Claude Code running on Foundry.

  • How to measure ROI by connecting spend to outcomes: for example, cost per completed task for API workloads, and commits and pull requests for developer teams.
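
To make the cost and ROI topics concrete, here is a minimal sketch of the arithmetic, assuming you already have per-call token counts tagged with a user and a team. It shows how model choice and cached prompt tokens change the cost of a call, how spend could be compared with a per-user dollar cap, and how cost per completed task could be computed per team. The model names, prices, record fields, and function names are all hypothetical; none of them are Foundry, Claude, or Gateway APIs or real rates, and any separate charge for writing to the cache is left out.

```python
from collections import defaultdict
from dataclasses import dataclass


@dataclass(frozen=True)
class Price:
    """USD per million tokens (hypothetical pricing structure)."""
    uncached_input: float
    cached_input: float
    output: float


# Hypothetical model names and made-up rates, for illustration only.
PRICES = {
    "large-model": Price(uncached_input=10.0, cached_input=1.0, output=50.0),
    "small-model": Price(uncached_input=2.0, cached_input=0.2, output=10.0),
}


@dataclass(frozen=True)
class Task:
    """Hypothetical usage record; assumes one API call per task."""
    user: str
    team: str
    model: str
    uncached_tokens: int
    cached_tokens: int
    output_tokens: int
    completed: bool


def task_cost(task):
    """Dollar cost of one task. Cache-write charges are not modeled."""
    price = PRICES[task.model]
    return (
        task.uncached_tokens * price.uncached_input
        + task.cached_tokens * price.cached_input
        + task.output_tokens * price.output
    ) / 1_000_000


def users_over_cap(tasks, cap_usd):
    """Report users whose total spend exceeds the cap (no enforcement)."""
    spend = defaultdict(float)
    for task in tasks:
        spend[task.user] += task_cost(task)
    return sorted(user for user, total in spend.items() if total > cap_usd)


def cost_per_completed_task(tasks):
    """Per-team spend on all tasks divided by the number completed."""
    spend = defaultdict(float)
    completed = defaultdict(int)
    for task in tasks:
        spend[task.team] += task_cost(task)  # failed tasks still cost money
        completed[task.team] += int(task.completed)
    # Teams with no completed tasks are omitted to avoid dividing by zero.
    return {team: spend[team] / n for team, n in completed.items() if n}


# Made-up sample data: every prompt is 10,000 tokens in total.
tasks = [
    Task("user-a", "support", "small-model", 1_000, 9_000, 500, True),
    Task("user-a", "support", "small-model", 1_000, 9_000, 500, False),
    Task("user-b", "platform", "large-model", 10_000, 0, 500, True),
]

for team, cost in cost_per_completed_task(tasks).items():
    print(f"{team}: ${cost:.4f} per completed task")
# support: $0.0176 per completed task
# platform: $0.1250 per completed task

print(users_over_cap(tasks, cap_usd=0.10))  # ['user-b']
```

Counting failed tasks in the numerator is a deliberate choice in this sketch: a cheaper model that fails more often may end up costing more per completed task than its per-call price suggests.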
