On demand

Claude in Microsoft Foundry: Tool Integrations in Practice

A single well-crafted prompt only gets an agent so far. This session shows how to extend agents with the tool integrations available for Claude in Microsoft Foundry hosted on Azure. We'll build workflows from scratch, covering the setup choices that matter most and how to get them right from the start.

Featured speakers

  • Amanda Wong

    Applied AI @ Anthropic

  • Haoran Cheng

    Product Manager @ Microsoft

What you’ll learn

  • How tool search, the MCP connector, web search, web fetch, and structured outputs work with Claude in Microsoft Foundry hosted on Azure, and how to confirm your environment is set up correctly

  • How to build an agent that uses tool search to pick the right tool, searches the web, pulls in a document, calls an external tool through the MCP connector, and returns a result shaped with structured outputs

  • How the MCP connector's scoping controls what data leaves your Azure environment, and which setup checks get all five tools running correctly the first time
