On demand

Claude in Microsoft Foundry: Tool Integrations in Practice

A single well-crafted prompt only gets an agent so far. This session shows how to extend agents with the tool integrations available for Claude in Microsoft Foundry, hosted on Azure. We'll build workflows from scratch and cover the setup choices that matter most, so you can get them right from the start.

Pre-recorded event: This is a rebroadcast of our 3 September session. Anthropic team members will be live in the chat to answer your questions.

Featured speakers

  • Amanda Wong

    Applied AI @ Anthropic

  • Haoran Cheng

    Product Manager @ Microsoft

What you’ll learn

  • How tool search, the MCP connector, web search, web fetch, and structured outputs work with Claude in Microsoft Foundry, hosted on Azure, and how to confirm your setup is correct

  • How to build an agent that uses tool search to pick the right tool, searches the web, pulls in a document, calls an external tool through the MCP connector, and shapes its result with structured outputs

  • How the MCP connector's scoping controls what data leaves your Azure environment, and which setup checks get all five integrations running correctly the first time
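As a rough preview, here is a minimal sketch of how the five integrations might be declared in one request body, along with a simple local setup check. It is not the session's code and sends nothing over the network. The field names and versioned tool type strings (such as web_search_20250305, mcp_toolset, and output_config) are assumptions modeled on the Anthropic Messages API; confirm them, any required beta headers, and whether they can be combined in one request against the current Foundry documentation. The deployment name, server URL, server name, tool name, schema, and both helper functions are hypothetical.

```python
import json

# Hypothetical shape for the agent's final answer.
ANSWER_SCHEMA = {
    "type": "object",
    "properties": {
        "summary": {"type": "string"},
        "sources": {"type": "array", "items": {"type": "string"}},
    },
    "required": ["summary", "sources"],
    "additionalProperties": False,
}


def build_request(deployment, question, mcp_url, allowed_mcp_tools):
    """Hypothetical helper: assemble a request body as a plain dict.

    ASSUMPTION: field names and tool type strings follow the Anthropic
    Messages API and may differ by version or on Foundry.
    """
    return {
        "model": deployment,
        "max_tokens": 2048,
        "messages": [{"role": "user", "content": question}],
        "mcp_servers": [{"type": "url", "url": mcp_url, "name": "tickets"}],
        "tools": [
            {"type": "tool_search_tool_regex_20251119",
             "name": "tool_search_tool_regex"},
            {"type": "web_search_20250305", "name": "web_search", "max_uses": 3},
            {"type": "web_fetch_20250910", "name": "web_fetch", "max_uses": 3},
            {
                "type": "mcp_toolset",
                "mcp_server_name": "tickets",
                # Deny by default; deferred tools are meant to be found via tool search.
                "default_config": {"enabled": False, "defer_loading": True},
                # Enable only the tools on the allowlist.
                "configs": {name: {"enabled": True} for name in allowed_mcp_tools},
            },
        ],
        "output_config": {
            "format": {"type": "json_schema", "schema": ANSWER_SCHEMA}
        },
    }


def check_setup(request):
    """Hypothetical helper: return a list of problems found in the request body."""
    problems = []
    tools = request.get("tools", [])

    # Each tool-based integration should be declared at least once.
    for prefix in ("tool_search_tool", "web_search", "web_fetch", "mcp_toolset"):
        if not any(tool["type"].startswith(prefix) for tool in tools):
            problems.append(f"missing tool: {prefix}")

    # Every MCP toolset should name a declared server and deny tools by default.
    servers = {server["name"] for server in request.get("mcp_servers", [])}
    for tool in tools:
        if tool["type"] != "mcp_toolset":
            continue
        name = tool["mcp_server_name"]
        if name not in servers:
            problems.append(f"undeclared MCP server: {name}")
        if tool.get("default_config", {}).get("enabled", True):
            problems.append(f"MCP tools enabled by default: {name}")

    # Structured outputs need a JSON schema format.
    output_format = request.get("output_config", {}).get("format", {})
    if output_format.get("type") != "json_schema":
        problems.append("missing structured output schema")
    return problems


# All argument values below are hypothetical placeholders.
request = build_request(
    deployment="my-claude-deployment",
    question="Summarize the release notes and check for related tickets.",
    mcp_url="https://mcp.example.com/mcp",
    allowed_mcp_tools=["search_tickets"],
)
print(json.dumps(request, indent=2))
print("problems:", check_setup(request))
```

The sketch denies MCP tools by default so that a tool added to the server later is not exposed until someone opts in. An allowlist like this limits which external tools can be called; it does not inspect the arguments sent to the tools you do allow.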

Claude in Microsoft Foundry: Tool integrations in practice (APAC rebroadcast) | Claude by Anthropic