On demand

Claude in Microsoft Foundry: Tool Integrations in Practice

A single well-crafted prompt only gets an agent so far. This session shows how to take agents further with the tool integrations available for Claude in Microsoft Foundry, hosted on Azure. We'll build workflows from scratch and cover the setup choices that matter most, including how to get them right from the start.

Pre-recorded event: This is a rebroadcast of our 3 September session. Anthropic team members will be in the chat live to answer your questions.

Featured speakers

  • Amanda Wong

    Applied AI @ Anthropic

  • Haoran Cheng

    Product Manager @ Microsoft

What you’ll learn

  • How tool search, the MCP connector, web search, web fetch, and structured outputs work with Claude in Microsoft Foundry hosted on Azure, and how to confirm your deployment is set up correctly

  • How to build an agent that uses tool search to pick the right tool, searches the web, pulls in a document, calls an external tool through the MCP connector, and returns a result shaped by structured outputs

  • How the MCP connector's scoping controls which data leaves your Azure environment, and which setup checks get all five tools running correctly the first time
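
For a rough feel of how these pieces could fit together, here is a minimal sketch that builds request bodies offline and checks the MCP scoping. It is not the agent built in the session. The tool type strings, field names (mcp_servers, mcp_toolset, default_config, output_config), and override rule are assumptions modeled on Anthropic's Messages API and should be checked against the current docs for your Foundry deployment. The model name, server URL, tool names, and helper functions are hypothetical.

```python
def build_research_request(model, question, mcp_url, allowed_tools):
    """Hypothetical helper: request body for the tool-using step (nothing is sent)."""
    return {
        "model": model,
        "max_tokens": 1024,
        "messages": [{"role": "user", "content": question}],
        # Assumed field names; "tickets" is a hypothetical server name.
        "mcp_servers": [{"type": "url", "url": mcp_url, "name": "tickets"}],
        "tools": [
            # Assumed versioned type strings; verify them for your deployment.
            {"type": "tool_search_tool_regex_20251119", "name": "tool_search_tool_regex"},
            {"type": "web_search_20250305", "name": "web_search", "max_uses": 3},
            {"type": "web_fetch_20250910", "name": "web_fetch", "max_uses": 3},
            {
                "type": "mcp_toolset",
                "mcp_server_name": "tickets",
                # Deny by default; defer definitions so tool search loads them on demand.
                "default_config": {"enabled": False, "defer_loading": True},
                # Re-enable only the tools on the allowlist.
                "configs": {name: {"enabled": True} for name in allowed_tools},
            },
        ],
    }


def build_format_request(model, findings):
    """Hypothetical helper: request body that shapes findings with a JSON schema."""
    schema = {
        "type": "object",
        "properties": {
            "summary": {"type": "string"},
            "sources": {"type": "array", "items": {"type": "string"}},
        },
        "required": ["summary", "sources"],
        "additionalProperties": False,
    }
    return {
        "model": model,
        "max_tokens": 512,
        "messages": [{"role": "user", "content": f"Summarize these findings:\n{findings}"}],
        # Assumed location of the structured-outputs setting.
        "output_config": {"format": {"type": "json_schema", "schema": schema}},
    }


def enabled_mcp_tools(request, server_tools):
    """Hypothetical setup check: which server tools does this request leave enabled?"""
    toolset = next(t for t in request["tools"] if t["type"] == "mcp_toolset")
    # Assumed rule: per-tool settings override the default, field by field.
    return [
        name
        for name in server_tools
        if {**toolset["default_config"], **toolset["configs"].get(name, {})}["enabled"]
    ]


# Hypothetical deployment name, URL, and tool names.
research = build_research_request(
    "my-claude-deployment",
    "Is our open ticket a known issue?",
    "https://mcp.example.com/mcp",
    ["lookup_ticket"],
)
formatting = build_format_request("my-claude-deployment", "Findings go here.")
exposed = enabled_mcp_tools(research, ["lookup_ticket", "export_all", "delete_ticket"])
print(exposed)  # ['lookup_ticket']
```

Denying by default means a tool later added to the server stays off until someone allowlists it, which limits the calls that can send data to that server. Keeping the formatting step in its own request is one simple way to test the schema separately from the tool calls.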

Claude in Microsoft Foundry: Tool integrations in practice (EMEA rebroadcast) | Claude by Anthropic