On demand

Claude IT Setup for Nonprofits

A working session for the person who administers Claude at your nonprofit, whether that's an IT lead, someone on the security team, or the staffer who ended up with the admin login. We'll walk through the full setup path in the order it should happen: identity and sign-in, data settings, features, launch, and bringing existing accounts into your organization. Along the way, we'll show exactly where each control lives in the admin console. You'll leave with a checklist of every step, so your organization can go from "provisioned" to "configured and in use."

Featured speakers

  • Aarushi Karandikar

    Applied AI @ Anthropic

  • Steve Simon

    Member of Technical Staff @ Anthropic

What you’ll learn

  • The five phases of Claude setup, in the order you should run them: identity and sign-in, data settings, features, launch, and bringing existing accounts into your organization

  • Where each setting lives in the admin console, and which settings need a leadership decision before you change them

  • How to test and verify your setup before you invite the rest of the team, using a checklist that covers every step and its console path
