On demand

Claude on Google Cloud: Monitoring and Securing Agents at Scale

Autonomous agents can now take actions across systems, make decisions without human review, and operate at scale. That raises two questions for security and IT teams: how do you enforce what an agent is allowed to do, and how do you trace and audit what it actually did? Join Anthropic and Google Cloud for a technical session on answering both in production: building Claude agents with the Claude Agent SDK, applying guardrails at every tool call, and sending traces and audit events to Google Cloud Observability.

Featured speakers

  • Roy Arsan

    Applied AI, Anthropic

  • Ivan Nardini

    Developer Relations Engineer (AI/ML), Google Cloud

What you’ll learn

  • How to give each agent a scoped identity and enforce per-agent and per-user policies with Agent Identity, Cloud IAM, and Agent Gateway

  • How Model Armor is designed to detect and block prompt injection, tool poisoning, and data leakage at runtime

  • How the Claude Agent SDK emits OpenTelemetry traces and audit events to Google Cloud Observability, and how its hooks and permission layers let you enforce policy on every tool call
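
The topics above share one pattern: check per-agent and per-user policy before each tool call, then record the decision. Here is a minimal sketch of that pattern, assuming in-memory allowlists and a list as the audit sink. All names in it (agents, users, tools, functions, and event fields) are hypothetical; it does not use the APIs of the Claude Agent SDK, Cloud IAM, Agent Gateway, or OpenTelemetry.

```python
import json
import time
from typing import Any, Callable

# Hypothetical allowlists standing in for a real policy source.
AGENT_POLICY = {"billing-agent": {"read_invoice", "issue_refund"}}
USER_POLICY = {
    "alice": {"read_invoice", "issue_refund"},
    "bob": {"read_invoice"},
}

# Hypothetical tools the agent can request.
TOOLS: dict[str, Callable[..., Any]] = {
    "read_invoice": lambda invoice_id: f"invoice {invoice_id}",
    "issue_refund": lambda invoice_id: f"refunded {invoice_id}",
}

# Assumption: a list stands in for an exporter to an observability backend.
audit_log: list[str] = []


def is_allowed(agent: str, user: str, tool: str) -> bool:
    """Allow a tool only if both the agent and the user are granted it."""
    # Unknown agents or users get an empty set, so the default is deny.
    return tool in (AGENT_POLICY.get(agent, set()) & USER_POLICY.get(user, set()))


def guarded_call(agent: str, user: str, tool: str, args: dict[str, Any]) -> Any:
    """Check policy, record the decision, then run the tool if allowed."""
    allowed = is_allowed(agent, user, tool)
    # Record before executing so denied and failing calls are audited too.
    # Only argument names are logged, which keeps values out of the audit trail.
    audit_log.append(json.dumps({
        "timestamp": time.time(),
        "agent": agent,
        "user": user,
        "tool": tool,
        "arg_names": sorted(args),
        "decision": "allow" if allowed else "deny",
    }))
    if not allowed:
        raise PermissionError(f"{agent} acting for {user} may not call {tool}")
    return TOOLS[tool](**args)


# alice may issue refunds through this agent.
result = guarded_call("billing-agent", "alice", "issue_refund", {"invoice_id": "A-1"})

# bob may not, even though the agent itself holds that permission.
try:
    guarded_call("billing-agent", "bob", "issue_refund", {"invoice_id": "A-1"})
except PermissionError as err:
    denial = str(err)
```

Intersecting the two allowlists means an agent cannot do more on a user's behalf than that user is permitted to do.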
