On demand

Building with Advanced Agent Capabilities for Claude on Vertex AI

In this technical workshop, we’ll dive into three capabilities for building advanced AI agents with Claude on Vertex AI: multi-layered memory architectures that persist and learn across sessions, advanced reasoning patterns that enable multi-step planning and self-correction, and custom tool integrations. You’ll see how these capabilities work in practice and how to implement them in production.

Featured speakers

  • Ivan Nardini

    Developer Relations Engineer (AI/ML) at Google Cloud

  • Alex Notov

    Technical Enablement Lead at Anthropic

What you’ll learn

  • How to build agents that maintain context across sessions and learn from past interactions

  • How to help agents break down complex tasks, plan sequences of actions, and self-correct

  • How to combine memory, reasoning, and custom tools into a single agent architecture
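
For a rough sense of how these three topics might fit together, here is a minimal sketch rather than the workshop’s own code. It pairs a two-layer memory (per-session notes plus lessons saved to a JSON file) with a plan, act, and self-correct loop around one custom tool. Every name in it (Memory, lookup_price, plan, revise, run_session, the price data) is hypothetical, and the plan and revise functions are simple stand-ins for steps where a real agent would call Claude on Vertex AI.

```python
import difflib
import json
import tempfile
from pathlib import Path

# Hypothetical data and custom tool, for illustration only.
PRICES = {"widget": 4, "gadget": 7}


def lookup_price(item):
    """Custom tool: return an item's price, raising KeyError if it is unknown."""
    return PRICES[item]


TOOLS = {"lookup_price": lookup_price}


class Memory:
    """Hypothetical two-layer memory: session notes plus persisted lessons."""

    def __init__(self, path):
        self.path = Path(path)
        self.working = []  # short-term layer, discarded when the session ends
        # Long-term layer, reloaded from disk at the start of each session.
        self.lessons = json.loads(self.path.read_text()) if self.path.exists() else {}

    def learn(self, wrong, right):
        """Save a correction so later sessions can avoid the same mistake."""
        self.lessons[wrong] = right
        self.path.write_text(json.dumps(self.lessons))


def plan(items, memory):
    """Stand-in for a model call: one tool step per item, applying known lessons."""
    return [("lookup_price", memory.lessons.get(item, item)) for item in items]


def revise(arg):
    """Stand-in for model self-correction: pick the closest known item name."""
    matches = difflib.get_close_matches(arg, list(PRICES), n=1)
    if not matches:
        raise LookupError(f"no correction found for {arg!r}")
    return matches[0]


def run_session(items, memory):
    """Run the plan, retrying a failed step once; return (total, retries)."""
    total, retries = 0, 0
    for tool_name, arg in plan(items, memory):
        try:
            result = TOOLS[tool_name](arg)
        except KeyError:
            fixed = revise(arg)
            result = TOOLS[tool_name](fixed)
            memory.learn(arg, fixed)  # persist only after the retry succeeds
            retries += 1
        memory.working.append((tool_name, arg, result))
        total += result
    return total, retries


with tempfile.TemporaryDirectory() as tmp:
    store = Path(tmp) / "lessons.json"
    request = ["widgt", "gadget"]  # the first item is deliberately misspelled
    first = run_session(request, Memory(store))
    second = run_session(request, Memory(store))  # new session, same store

print(first)   # (11, 1): one step needed self-correction
print(second)  # (11, 0): the saved lesson avoided the retry
```

The second session starts with empty working memory but reloads the saved lesson, so its plan is correct on the first try.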
