Dec 17, 2026 — 1:00 – 2:00 PM PT

Claude Rearview Roadmap Review: December 2026

Your rollout plan depends on knowing what’s changed and what matters most. Claude ships updates across chat, Cowork, Claude Code and the Claude Platform every month, and release notes alone can’t tell you which ones affect your org.

Join the Anthropic product team for a live look back at what shipped and what each change means for your admins and users. One launch gets a full demo, and the session includes 15 minutes of open Q&A.

Featured speaker

  • Steph Soderborg

    Product Strategy & Operations @ Anthropic

What you’ll learn

  • Which recent launches are ready to turn on, and the admin settings that come with them

  • What changed across Claude apps, enterprise controls and the Claude Platform

  • How one launch works end to end, in a live demo

  • Where to find setup guides for everything we cover
