Nov 19, 2026 — 1:00 – 2:00 PM PT

Claude Rearview Roadmap Review: November 2026

Your rollout plan depends on knowing what’s changed and what matters most. Claude updates ship across chat, Cowork, Claude Code and the Claude Platform every month, and release notes can’t tell you which changes affect your org.

Join the Anthropic product team for a live look back at what shipped and what each change means for your admins and users. One launch gets a full demo, and the session includes 15 minutes of open Q&A.

Featured speaker

  • Steph Soderborg

    Product Strategy & Operations @ Anthropic

What you’ll learn

  • Which recent launches are ready to turn on, and the admin settings that come with them

  • What changed across Claude apps, enterprise controls and the Claude Platform

  • How one launch works end to end, in a live demo

  • Where to find setup guides for everything we cover
