Oct 22, 2026 — 2:00 – 2:45 PM PT

Claude Rearview Roadmap Review: October 2026

Your rollout plan depends on knowing what’s changed and what matters most. Claude ships updates every month across chat, Cowork, Claude Code and the Claude Platform, and release notes alone can’t tell you which ones affect your org.

Join the Anthropic product team for a live look back at what shipped and what each change means for your admins and users. One launch gets a full demo, and the session includes 15 minutes of open Q&A.

Featured speakers

  • Steph Soderborg

    Product Strategy & Operations @ Anthropic

  • Isaac Payne

    Enterprise & Solutions Marketing @ Anthropic

What you’ll learn

  • Which recent launches are ready to turn on, and the admin settings that come with them

  • What changed across Claude apps, enterprise controls and the Claude Platform

  • How one launch works end to end, in a live demo

  • Where to find setup guides for everything we cover
