On demand

Claude Science AMA: How to accelerate scientific discovery

A scientist's work is scattered across dozens of disconnected tools, databases, and compute environments, and every transition between them costs time and context.

Claude Science, the AI workbench for every stage of scientific research, is built to reduce this toil. Join our product team for live demos and an open Q&A on how to accelerate scientific discovery.

Bonus: hear from one of our recent Claude Science hackathon winners about how she’s deploying agents in cancer research workflows and what she has learned along the way.

Featured speakers

  • Alexander Tarashansky, PhD

    Claude Science Lead Engineer @ Anthropic

  • Faith Ogundimu, PhD Candidate

    Cancer Epigenomics Research @ RCSI, Claude Science Hackathon Winner

  • Araba Koomson

    Account Executive @ Anthropic

What you’ll learn

  • Why Anthropic built Claude Science, and what problems it solves for scientists

  • How Claude accelerates scientific discovery, shown through live demos

  • What it takes to get started, including tutorials and best practices
