On demand

Claude Security: Putting Claude to Work for Defenders

The metric that matters for security teams today is time from scan to shipped fix. Claude Security is built to shorten it: it scans your codebase the way a security researcher would, validates each finding before it reaches your team, and generates a targeted patch you can open and work through in Claude Code.
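
One way a team might track time from scan to shipped fix is sketched here. This is a minimal illustration, not a Claude Security API or its data format: the Finding record, its fields, the median_scan_to_fix helper, the choice of median, and the sample timestamps are all hypothetical.

```python
from dataclasses import dataclass
from datetime import datetime, timedelta
from statistics import median
from typing import Iterable, Optional


@dataclass(frozen=True)
class Finding:
    """Hypothetical record; not a Claude Security schema."""
    scanned_at: datetime                   # when the scan reported the issue
    validated: bool                        # whether the finding was confirmed
    shipped_at: Optional[datetime] = None  # None while the fix is still open


def median_scan_to_fix(findings: Iterable[Finding]) -> Optional[timedelta]:
    """Hypothetical helper: median scan-to-ship time, or None if nothing shipped."""
    durations = [
        f.shipped_at - f.scanned_at
        for f in findings
        # Assumption: only validated findings with a shipped fix count.
        if f.validated and f.shipped_at is not None
    ]
    return median(durations) if durations else None


# Made-up sample data, for illustration only.
scan = datetime(2025, 1, 6, 9, 0)
findings = [
    Finding(scan, True, scan + timedelta(hours=6)),
    Finding(scan, True, scan + timedelta(hours=30)),
    Finding(scan, True, scan + timedelta(hours=48)),
    Finding(scan, True),   # still open, so excluded
    Finding(scan, False),  # not validated, so excluded
]

print(median_scan_to_fix(findings))  # 1 day, 6:00:00
```

The median keeps one slow fix from dominating the result. Because open findings are excluded, the number is best read alongside a count of what is still unfixed.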

Join us for a live demo of how Claude Security, in public beta for Claude Enterprise customers, takes you from first scan to merged fix. We’ll also share how this work connects to Anthropic’s safety research, why we built for defenders first, and what we learned with hundreds of teams during the preview. A Q&A follows the demo.

What you’ll learn

  • Why Anthropic built this: How Claude Security connects to our safety research and why we put these capabilities in defenders’ hands first

  • Scan to fix, live: A full walkthrough of running a first scan, reviewing a validated finding, and working through a targeted patch in Claude Code

  • Where it fits in your stack: How teams are slotting Claude Security into existing AppSec review, triage, and detection workflows without ripping anything out

  • What we learned in preview: Lessons from hundreds of teams on detection quality, faster turnaround from finding to fix, and the move from individual scans to ongoing coverage

  • Open Q&A with the team that built it: Bring your deployment, integration, and roadmap questions