Oct 15, 2026 — 10:00 – 10:45 AM PT

Claude Tag on-call: A new teammate in your incident channel

We open on an incident. An alert fires in a Slack channel and, without anyone typing a prompt, Claude reads the logs, repos and runbooks, posts a first read with likely causes, drafts the fix as a pull request, briefs a responder who joins late, and has a postmortem draft waiting.

Then we rewind and show how it did each step: what it read, the short instruction that made it act on its own, where it followed the playbook and where it found its own path. Along the way you see what Claude Tag is: Claude working in Slack as a teammate, with people approving every action. We finish by walking through setup in settings, so you can do the same in your own channel the next day.

What you’ll learn

  • What Claude Tag is and how it works inside a Slack channel

  • What it does when an alert lands, and how it gets from that alert to a pull request for a person to merge

  • How handoffs, incident summaries and postmortem drafts come out of the thread

  • How to set it up in one sitting, and what admins control
