Multiple dates

Configuring Claude: Guidance for Enterprise Admins

Multiple sessions are available. Choose your preferred date and time on the form.

You’ve signed up for Claude Enterprise! Now let’s get the setup right and make sure your users have everything they need on day one.

Join the Anthropic Customer Success team for a hands-on walkthrough of the settings that matter most when you first set up your org: SSO and SCIM; roles and permissions; connectors, skills, and plugins; model defaults and data settings; and the per-product settings for the Claude app, Cowork, and Claude Code. The session is mostly demos, with dedicated time for live Q&A.

Featured speakers

  • Mark Dominguez

    Customer Success @ Anthropic

  • Shannon McNeil

    Customer Success @ Anthropic

What you’ll learn

  • Set up identity and access: connect SSO and SCIM, then use groups and custom roles to give each team the right access and tools.

  • Choose your org defaults: the default model, model access, data retention, and the other settings that matter most for governance.

  • Extend Claude’s capabilities: which connectors, skills, and plugins to enable first, and what to configure in the Claude app, Cowork, and Claude Code.

  • Avoid common mistakes: the setup issues admins hit most often and how to prevent them.
