Dec 18, 2026 — 10:00 – 11:00 AM PT

Connectors: put Claude to work in the tools you use every day

Join Anthropic and our partner Andela for a 60-minute live session on connecting Claude to the email, calendar, file and chat tools you already use. If you copy and paste into Claude to give it context, this session is for you. You’ll see how connectors bring that context in and let Claude take action, watch live demos on everyday work, and leave with a first task to try this week. Live Q&A follows.

Featured speakers

  • Cory Hymel

    Head of Research, Andela

  • Ethan Abrams

    Customer Success, Anthropic

What you’ll learn

  • Why context matters. See the same request answered with and without access to your work, and learn why the difference changes what you can trust.

  • How to add a connector. Where to find connectors in Claude, how to add one, and how to choose what Claude can do on its own and what needs your approval.

  • How to ask for action. How to write a request that says what to do, where to do it and what you want to review first.

  • What it looks like on real work. Live demos, including finding the emails still waiting on your reply and turning a daily spreadsheet into a report. All demo data is fictional.

  • What to take home. A one-week challenge to put a connector to work on a task of your own.
