Multiple dates

Controlling Cost and Maximizing Value: Guidance for Enterprise Admins

Multiple sessions available. Choose your preferred date and time on the form.

Join Anthropic for a practical session on controlling Claude Enterprise costs and getting value from that spend. In 45 minutes, we'll walk through a lightweight setup that one admin can turn on the same day to keep spend visible and within the limits you set: model defaults, spend limits and threshold alerts, per-teammate spend visibility, natural-language answers to cost questions from Analytics Chat, and usage and cost reporting through the Analytics API.
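
To give a feel for how a spend limit and threshold alerts fit together, here is a minimal sketch of the idea. It is not how Claude Enterprise implements alerts. The function name, the percentages, and the amounts are all hypothetical, and it assumes spend only grows within a billing period.

```python
# Hypothetical alert levels, as percentages of the spend limit (assumption).
ALERT_PERCENTAGES = (50, 75, 90, 100)


def crossed_thresholds(previous_cents, current_cents, limit_cents,
                       percentages=ALERT_PERCENTAGES):
    """Return the alert levels crossed between two spend readings.

    Hypothetical helper. Amounts are integer cents, and the comparison is
    cross-multiplied by 100, so no floating-point rounding is involved.
    """
    return [
        pct
        for pct in percentages
        # Below the threshold at the last reading, at or above it now.
        if previous_cents * 100 < limit_cents * pct <= current_cents * 100
    ]


# Made-up amounts: spend moves from $200 to $400 against a $500 limit.
print(crossed_thresholds(20_000, 40_000, 50_000))  # [50, 75]
```

Comparing against the previous reading means each level is reported once, when it is crossed, rather than on every check afterward.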

Then we'll show how to attribute value, not just tokens, so you can tell that story to your leadership. We'll demo key settings throughout and discuss how best to approach deploying Claude across your organization.

Featured speakers

  • Mark Dominguez

    Customer Success @ Anthropic

  • Shannon McNeil

    Customer Success @ Anthropic

What you’ll learn

  • Understand what drives your bill: tokens used and the model doing the work.

  • Track and report: the analytics dashboard, Analytics Chat, members' visibility into their own spend, the spend report CSV export, the Analytics API for usage and cost data, and the Compliance API for audit logs.

  • Control spend: spend limits at the org, group, and member levels; threshold alerts for admins and members; model defaults and model access; and the Admin API for setting member limits at scale.

  • Prove the value: the Claude Code Value tab (beta) in the analytics dashboard, plus a simple operating loop to run each quarter (set defaults, monitor, share results, adjust).
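
The two cost drivers in this list, tokens used and the model doing the work, can be sketched as a small per-member rollup over a CSV. This assumes a flat per-token rate for input and output on each model. The column names, model names, rates, and rows are all hypothetical placeholders: they are not Anthropic pricing and not the layout of the actual spend report export.

```python
import csv
import io
from collections import defaultdict
from decimal import Decimal

# Hypothetical (input, output) rates in dollars per million tokens.
# Placeholders only, not real model names or prices.
RATES = {
    "model-small": (Decimal("2"), Decimal("4")),
    "model-large": (Decimal("20"), Decimal("40")),
}

# Made-up rows with assumed column names.
SAMPLE_CSV = """member,model,input_tokens,output_tokens
member-a,model-small,1000000,500000
member-b,model-large,1000000,500000
"""


def spend_by_member(csv_text, rates):
    """Hypothetical helper: total tokens times model rate for each member."""
    totals = defaultdict(Decimal)
    for row in csv.DictReader(io.StringIO(csv_text)):
        input_rate, output_rate = rates[row["model"]]
        # Rates are per million tokens, so divide the weighted sum by 1,000,000.
        weighted = (int(row["input_tokens"]) * input_rate
                    + int(row["output_tokens"]) * output_rate)
        totals[row["member"]] += weighted / 1_000_000
    return dict(totals)


for member, cost in spend_by_member(SAMPLE_CSV, RATES).items():
    print(f"{member}: ${cost:.2f}")
# member-a: $4.00
# member-b: $40.00
```

Both members use the same number of tokens here, so the gap comes entirely from the model, which is why model defaults act as a cost control.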
