On demand

Cooking with Claude: Building an SRE Incident Response Agent

Join Gagan Bhat from Anthropic's Applied AI team for a live session on building an SRE incident response agent with Claude Managed Agents.

In this session, you'll wire it together end-to-end, live in the terminal. We’ll show how a webhook kicks off the agent with a single API call, how a Skill teaches it your team's runbook conventions, and how custom tools let it open a PR and gate that action behind a human's final call - all with full observability in the Console.
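
To make the webhook step concrete, here is a minimal sketch of turning an alert payload into one call that starts the agent. It is not the session's code or the Claude Managed Agents API: FakeAgentClient, start_session, the agent ID, and the payload fields (service, severity, summary) are all hypothetical names used for illustration.

```python
import json
from dataclasses import dataclass, field


@dataclass
class FakeAgentClient:
    """Hypothetical stand-in for a real API client; it only records calls."""
    sessions: list = field(default_factory=list)

    def start_session(self, agent_id: str, prompt: str) -> str:
        self.sessions.append({"agent_id": agent_id, "prompt": prompt})
        return f"session-{len(self.sessions)}"


def handle_webhook(body: str, client: FakeAgentClient,
                   agent_id: str = "sre-agent") -> str:
    """Validate an alert payload, then start one agent session for it."""
    alert = json.loads(body)
    # Hypothetical fields; real alerting tools define their own schemas.
    missing = [k for k in ("service", "severity", "summary") if k not in alert]
    if missing:
        raise ValueError(f"payload is missing fields: {missing}")
    prompt = (
        f"[{alert['severity']}] {alert['service']}: {alert['summary']}. "
        "Investigate using the team runbook."
    )
    # The single outbound call that kicks off the agent.
    return client.start_session(agent_id, prompt)


client = FakeAgentClient()
payload = json.dumps(
    {"service": "checkout", "severity": "high", "summary": "error rate rising"}
)
session_id = handle_webhook(payload, client)
print(session_id)  # session-1
```

In this arrangement the handler stays thin: it checks the payload and hands off, leaving the runbook conventions to the Skill rather than to webhook code.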

About Cooking with Claude

Cooking with Claude is a series of live sessions built on Claude Cookbook, a free, open library of practical guides and runnable examples for building with Claude. Each Cookbook example is a complete, working build written by Anthropic's Applied AI team (and community contributors) that shows you exactly how something is done, end to end, in code you can run and adapt. In our live sessions, the authors walk you through a build and answer your questions in real time.

What you’ll learn

  • Upload a Skill and attach it to a Claude Managed Agent

  • Mix the built-in toolset with custom tools your own application handles

  • Start a session from a webhook payload

  • Gate a destructive action behind human approval

  • Read the full session trace in the Console
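
Two of these topics, custom tools your application handles and the human approval gate, can be sketched together as a small dispatcher. This is one possible shape under stated assumptions, not the session's implementation: the tool names, handle_tool_call, the approve callback, and the local log are hypothetical, and the tools return placeholder strings instead of touching a real repository.

```python
from typing import Callable


def list_recent_deploys(service: str) -> str:
    # Hypothetical read-only tool; returns a placeholder string.
    return f"recent deploys for {service}"


def open_pull_request(title: str) -> str:
    # Hypothetical tool with side effects; returns a placeholder string.
    return f"opened PR: {title}"


# Custom tools run by the application itself, keyed by tool name.
CUSTOM_TOOLS: dict[str, Callable[..., str]] = {
    "list_recent_deploys": list_recent_deploys,
    "open_pull_request": open_pull_request,
}
# Tools that may run only after a human says yes.
NEEDS_APPROVAL = {"open_pull_request"}


def handle_tool_call(name: str, args: dict,
                     approve: Callable[[str, dict], bool], log: list) -> str:
    """Run a custom tool, asking for approval first when the tool is gated."""
    if name not in CUSTOM_TOOLS:
        raise KeyError(f"unknown custom tool: {name}")
    if name in NEEDS_APPROVAL and not approve(name, args):
        # The tool is skipped; the refusal becomes the result the agent sees.
        result = f"denied by reviewer: {name}"
    else:
        result = CUSTOM_TOOLS[name](**args)
    log.append((name, result))
    return result


log: list = []
pr_args = {"title": "Roll back config change"}
# The lambdas stand in for a human reviewer's decision.
denied = handle_tool_call("open_pull_request", pr_args, lambda n, a: False, log)
opened = handle_tool_call("open_pull_request", pr_args, lambda n, a: True, log)
print(denied)  # denied by reviewer: open_pull_request
print(opened)  # opened PR: Roll back config change
```

Because the check lives in application code rather than in the prompt, a gated tool cannot run through this path without an explicit yes.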
