On demand

Cowork for Nonprofits

Cowork is Claude you can hand work off to, not just chat with: you describe what you need, point it at the source material, and it returns a finished deliverable. In this one-hour session, we'll build a real nonprofit deliverable live, then put it on a schedule so next month's version is ready before anyone asks. Come with a report your team rebuilds every month, and leave knowing how Cowork can build it for you.

Featured speakers

  • Alex Lyons

    Customer Success, Beneficial Deployments @ Anthropic

  • Melissa Heinz

    Beneficial Deployments @ Anthropic

What you'll learn

  • When to hand a job to Cowork instead of chatting with Claude, and which kinds of nonprofit work Cowork is suited for

  • How to set up a job Cowork can finish on its own: which files to give it, how to describe the deliverable, and how to check its work

  • How to turn a one-time build into a recurring one with scheduled tasks, so board packets, funder updates, and monthly reports assemble themselves