On demand

Cowork Workshop: Foundations

Join Anthropic's Cowork team for a hands-on introduction to Cowork, the mode of Claude that goes beyond chat and lets you delegate real, multi-step work. In one hour, we'll go from setup to a finished deliverable, show how to teach Claude the way your team works, and walk through the features that let Cowork gather context from your existing tools, your browser, and your documents.

Featured speakers

  • Amelia Pedone

    Customer Success @ Anthropic

  • Matt Piccolella

    Product @ Anthropic

What you’ll learn

  • What Cowork is and how to hand it your first task: installing the desktop app, pointing Claude at a working folder, connecting your tools, and delegating a piece of work end to end.

  • How to teach Cowork the way your team works: global instructions, projects, skills, and plugins that encode your processes so Claude runs them the way you would.

  • How to use Cowork wherever your work lives: Claude in Chrome for web apps and dashboards, and Claude for M365 for in-document editing across Word, Excel, PowerPoint, and Outlook.
