Multiple dates

Cyber at the Frontier, Level 1: Defend at the Speed of AI

Attackers now run AI agents. Learn to defend at the same speed.

The time from a public patch to a working attack has dropped from weeks to hours. In this free 90-minute virtual workshop from Anthropic, built for security individual contributors and leaders, you'll see what changed and then get hands-on with Claude for defense: map what you run, build a threat model, take one flaw from scan to a draft fix with the Claude Security plugin, and leave with a plan for the first hour of an incident.

What you'll do

  • See what changed: how attackers use AI agents today, why the patch window is now hours, and what AI can and can't do for defenders
  • Know what you have: build a systems inventory with Claude, including what each system runs and who owns it
  • Threat model first: have Claude interview you and draft a short threat model that tells you which findings matter
  • Find and fix: walk through the Claude Security plugin in a guided browser simulation, read its checked findings, and review a draft fix that a person must approve
  • Plan your first hour: build a first-hour incident response plan with clear owners
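
For a rough idea of what the systems inventory step might produce, here is a minimal sketch in Python. It records what each system runs and who owns it, then answers two questions you may need quickly when a patch goes public: which systems run the affected component, and which have no owner to call. The `System` record, the helper functions, and the sample entries are all hypothetical. They are not the workshop's template or output from Claude.

```python
from dataclasses import dataclass
from typing import List, Optional


# Hypothetical record: field names are assumptions for illustration.
@dataclass
class System:
    name: str
    runs: List[str]       # components or software the system runs
    owner: Optional[str]  # None means no owner has been recorded yet


def systems_running(inventory: List[System], component: str) -> List[str]:
    """Return the names of systems that list the given component."""
    return [s.name for s in inventory if component in s.runs]


def unowned(inventory: List[System]) -> List[str]:
    """Return the names of systems with no recorded owner."""
    return [s.name for s in inventory if s.owner is None]


# Made-up sample entries, not real systems.
inventory = [
    System("billing-api", ["nginx", "postgres"], "payments-team"),
    System("legacy-reports", ["nginx"], None),
]

print(systems_running(inventory, "nginx"))  # ['billing-api', 'legacy-reports']
print(unowned(inventory))                   # ['legacy-reports']
```

A system that appears in both lists is a gap worth closing before an incident, because nobody is assigned to patch it.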

Who should attend

  • Security individual contributors and leaders, from engineers and analysts to managers, directors and VPs, across application security, security operations, cloud and infrastructure security, IT, and risk and compliance
  • Engineering leaders who own the security of their code
  • Anyone in these roles who is new to using AI for security work, or has only used it to read reports and sort alerts

What you'll learn

You'll leave with:

  • The start of a systems inventory and a threat model
  • A first-hour incident response plan
  • A guided walkthrough of the Claude Security plugin, plus a link to point it at one repo of your own (requires Claude Code and paid access)
  • Your 30-day next steps and three numbers to track: time from finding to a fix running in production, people-minutes per fix, and findings closed with proof
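
The three numbers to track could be computed from a simple findings log. This is a minimal sketch, assuming you record when each finding was found, when its fix reached production, the people-minutes spent, and whether proof was attached. The `Finding` record, the `three_numbers` helper, the sample data, and the choice of median, mean, and count are all assumptions for illustration, not the workshop's definitions.

```python
from dataclasses import dataclass
from datetime import datetime
from statistics import mean, median
from typing import List, Optional


# Hypothetical record: field names are assumptions for illustration.
@dataclass
class Finding:
    found_at: datetime
    fixed_in_prod_at: Optional[datetime]  # None while the finding is open
    people_minutes: float                 # human time spent on the fix
    has_proof: bool                       # evidence that the fix works


def three_numbers(findings: List[Finding]) -> dict:
    """Summarize only the findings whose fix is running in production."""
    fixed = [f for f in findings if f.fixed_in_prod_at is not None]
    hours = [
        (f.fixed_in_prod_at - f.found_at).total_seconds() / 3600
        for f in fixed
    ]
    return {
        # Assumed aggregations: median, mean, and a plain count.
        "median_hours_to_prod": median(hours) if fixed else None,
        "mean_people_minutes": mean(f.people_minutes for f in fixed) if fixed else None,
        "closed_with_proof": sum(1 for f in fixed if f.has_proof),
    }


# Made-up sample data, not real results.
sample = [
    Finding(datetime(2025, 1, 6, 9), datetime(2025, 1, 6, 15), 40.0, True),   # 6 hours
    Finding(datetime(2025, 1, 6, 10), datetime(2025, 1, 8, 10), 90.0, False), # 48 hours
    Finding(datetime(2025, 1, 7, 9), None, 15.0, False),                      # still open
]

print(three_numbers(sample))
```

A median keeps one very slow fix from dominating the time-to-production figure. Open findings are left out of this sketch, so it may help to track their count alongside these numbers.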
