On demand

Transform Legacy Systems into Strategic Assets: Code Modernization with AI

Join Anthropic and Deloitte for a webinar on how leading enterprises are using agentic AI to accelerate modernization initiatives, from legacy COBOL migrations to microservices transformations.

Discover how enterprises are combining Claude Code with tested, AI-driven software development life cycle frameworks to achieve modernization outcomes in weeks, not years, while preserving critical business logic and reducing risk.

Featured speakers

  • Siva Muthu

    Engineering Market Offering Leader @ Deloitte Consulting LLP

  • Phuong LeCong

    Senior Engineering Leader @ Deloitte Consulting LLP

  • Kia Amiri

    Product Lead @ Anthropic

  • Mahima Rupakula

    Applied AI, Hardware Design @ Anthropic

  • Saqib Mustafa

    Head of Partner Marketing @ Anthropic

What you’ll learn

  • Real-World Modernization Strategies: Tested frameworks for decommissioning legacy mainframe batch jobs and replacing them with serverless functions.

  • The Business Case for Modernization: Quantifying what technical debt costs in developer productivity.

  • Implementation Guidance: Building a phased approach from pilot to enterprise-wide transformation.

  • Live Technical Demonstrations: See Claude Code analyze legacy codebases and extract hidden dependencies.
