On demand

Deploying Claude Cowork across the Enterprise — with PayPal

Rolling Claude Cowork out to a handful of early adopters is one thing. Rolling it out to an entire organization is another.

This session is for the people who own that rollout. Claude Cowork is now generally available, and the Claude desktop app gives you a single deployment that covers the whole organization: Cowork for knowledge work and Code for engineering.

We’ll walk through the new enterprise features: role-based access controls that scope access by group, group-level spend caps for predictable costs, usage analytics and OpenTelemetry support for monitoring, and granular admin controls over connectors and tools.

You’ll also hear from PayPal on how they’re rolling Cowork out across their teams, including what’s working, what they’re watching, and how these controls have shaped their deployment plan.

Featured speakers

  • Jarred Keneally

    Senior Director of Product Management, AI Technology @ PayPal

  • John Lopus

    Applied AI @ Anthropic

  • Amber Yin

    Customer Success @ Anthropic

What you’ll learn

  • Role-based access controls in practice: creating groups, assigning custom roles, and scoping which capabilities each team can use (Cowork, Code, web search, connectors, and more).

  • Group-level spend caps that give you predictable per-team costs without limiting individual productivity.

  • Monitoring and admin controls: usage analytics in the admin dashboard and the Analytics API, expanded OpenTelemetry support, and granular connector permissions.

  • A phased rollout plan that has worked for other enterprise teams.
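
To picture how the first two topics fit together, here is a minimal sketch of group-scoped roles combined with a group-level spend cap. It is a conceptual model only, not Anthropic’s admin interface or API: the role names, capability strings, the Group class, its authorize method, and all amounts are hypothetical. A group’s cap gives each member the same monthly limit.

```python
from dataclasses import dataclass, field

# Hypothetical custom roles, each mapped to the capabilities it unlocks.
ROLES = {
    "knowledge_worker": frozenset({"cowork", "web_search", "connectors"}),
    "engineer": frozenset({"cowork", "code", "web_search", "connectors"}),
}


@dataclass
class Group:
    """Hypothetical model of a team with one role and one per-member limit."""

    name: str
    role: str
    spend_cap_cents: int
    spent_cents: dict[str, int] = field(default_factory=dict)

    def authorize(self, member: str, capability: str, cost_cents: int) -> bool:
        # Access check: the group's role must include the capability.
        if capability not in ROLES[self.role]:
            return False
        # Spend check: a member's usage pauses once they reach the cap.
        spent = self.spent_cents.get(member, 0)
        if spent >= self.spend_cap_cents:
            return False
        # Only approved requests count against the member's limit.
        self.spent_cents[member] = spent + cost_cents
        return True


# Illustrative amounts, in cents.
finance = Group("finance", role="knowledge_worker", spend_cap_cents=10_000)
print(finance.authorize("ana", "cowork", 6_000))      # True: allowed and under the cap
print(finance.authorize("ana", "code", 100))          # False: role does not include Code
print(finance.authorize("ana", "web_search", 4_000))  # True: reaches the cap
print(finance.authorize("ana", "cowork", 100))        # False: ana has reached the cap
print(finance.authorize("ben", "cowork", 6_000))      # True: ben has his own limit
```

In this sketch the cap is set on the group but applies to each member separately, not to the group’s total.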
