On demand

Deploying multi-agent systems using MCP and A2A with Claude on Vertex AI

Explore how to build and connect AI agents that collaborate as high-performing multi-agent systems. This webinar, presented by Anthropic and Google Cloud, covers the practical implementation of multi-agent systems using the Model Context Protocol (MCP) and the Agent-to-Agent (A2A) protocol with Claude on Vertex AI. Through live demonstrations and real-world examples, we'll show how these standards enable tool integration, context sharing, task delegation between agents, and more.

Featured speakers

  • Ivan Nardini

    Developer Relations Engineer (AI/ML) at Google Cloud

  • Alex Notov

    Technical Enablement Lead at Anthropic

What you’ll learn

  • How MCP and A2A complement each other

  • How to deploy an MCP server on Google Cloud

  • How to start building servers and clients from scratch for these standards

  • How to use advanced implementation patterns for production development
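
As a preview of how the two standards can complement each other, here is a minimal sketch, not code from the webinar. It assumes a common division of labor: MCP connects an agent to its tools, and A2A lets one agent delegate a task to another, with both exchanging JSON-RPC 2.0 messages. The message shapes are simplified approximations of the two specifications, and direct function calls stand in for a network transport. The stock data, the check_stock tool, and every function name are hypothetical. No call to Claude or Vertex AI is made.

```python
import json

STOCK = {"widget": 12, "gadget": 0}  # Hypothetical data behind the tool.


def reply(req, result=None, error=None):
    """Serialize a JSON-RPC 2.0 response carrying either a result or an error."""
    body = {"error": error} if error else {"result": result}
    return json.dumps({"jsonrpc": "2.0", "id": req["id"], **body})


def rpc(endpoint, method, params):
    """Hypothetical client helper: a function call stands in for the transport."""
    request = {"jsonrpc": "2.0", "id": 1, "method": method, "params": params}
    response = json.loads(endpoint(json.dumps(request)))
    if "error" in response:
        raise RuntimeError(response["error"]["message"])
    return response["result"]


def tool_server(raw):
    """MCP-style server (simplified: no initialization handshake)."""
    req = json.loads(raw)
    if req["method"] == "tools/list":
        schema = {"type": "object", "properties": {"item": {"type": "string"}}}
        return reply(req, {"tools": [{"name": "check_stock", "inputSchema": schema}]})
    if req["method"] == "tools/call":
        if req["params"]["name"] != "check_stock":
            return reply(req, error={"code": -32602, "message": "Unknown tool"})
        count = STOCK.get(req["params"]["arguments"]["item"], 0)
        return reply(req, {"content": [{"type": "text", "text": str(count)}]})
    return reply(req, error={"code": -32601, "message": "Method not found"})


def inventory_agent(raw):
    """A2A-style agent (assumed, simplified message fields)."""
    req = json.loads(raw)
    if req["method"] != "message/send":
        return reply(req, error={"code": -32601, "message": "Method not found"})
    # A real agent would let the model interpret the text and choose a tool;
    # here the whole text is treated as the item name.
    item = req["params"]["message"]["parts"][0]["text"]
    call = {"name": "check_stock", "arguments": {"item": item}}
    count = rpc(tool_server, "tools/call", call)["content"][0]["text"]
    part = {"kind": "text", "text": f"{item}: {count} in stock"}
    return reply(req, {"role": "agent", "parts": [part]})


def delegate(item):
    """Orchestrator side: hand the task to the agent and return its text answer."""
    message = {"role": "user", "parts": [{"kind": "text", "text": item}]}
    result = rpc(inventory_agent, "message/send", {"message": message})
    return result["parts"][0]["text"]


print(delegate("widget"))  # prints "widget: 12 in stock"
```

In this sketch the orchestrator never talks to the tool server. It only messages the inventory agent, so that agent could change its tools without affecting its callers.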
