Oct 13, 2026 — 10:00 – 11:00 AM PT

DRI-ing Your Career

Your career is yours. It always was, but when the market was hot, it didn't seem like you needed to think about it. Now you do. This session is about being the DRI (Directly Responsible Individual) for your own career: recognizing the power you actually have to shape it, developing yourself when no one else is offering to help, and getting coachable enough to grow from the hard moments. This topic is personal, so there are no clear-cut answers. Instead, we'll give you some structures and prompts to help you figure out what makes sense for you.

This session is part of the Guest Lecture: Leadership in Engineering series. Views expressed are the speakers' own, not Anthropic's.

Featured speakers

  • Jean Hsu

    VPE @ Circuit & Chisel

  • Cate Huston

    Fractional CTO @ Twill

What you’ll learn

  • Set a career goal that's genuinely in your control (a "proximate objective") and start planning it with a simple framework.

  • Get more out of feedback: separate what to act on from what to set aside.

  • Spot the signals that it's time to move on.
