Dec 3, 2026, 11:20–11:50 AM PT

Engineers, agents, and Black Friday: what Shopify learned at peak

Every Black Friday, millions of merchants run their biggest weekend on Shopify. This year, AI agents shop alongside those merchants’ customers. Shopify’s engineers spent nine months getting the platform ready, with help from agents of their own that review deploys and suggest load tests. Farhan Thawar, VP and Head of Engineering, shares what the weekend revealed about Shopify’s systems, people, and agents.

Part of the Guest Lecture Series on Engineering Leadership. The speaker’s views are their own and don’t represent Anthropic.

Featured speaker

  • Farhan Thawar

    VP and Head of Engineering, Shopify

What you’ll learn

  • How to break your systems on purpose, months before your customers can

  • How to keep engineers and agents merging through a deploy freeze without putting the peak at risk

  • How to test an AI tool against your team’s past decisions before you trust it with new ones

  • Where agents earned their place in peak preparation, and where a person still has to make the call
