On demand

Enterprise Readiness: A CISO's Guide to Deploying Claude

The best security teams don't block AI. They lead the rollout, with full visibility into who uses it, what data it touches, and what agents can do.

Anthropic's Dor Fledel and Belinda Neal walk through what a successful enterprise rollout looks like, whether you're standing up Claude Enterprise for the first time or expanding from chat into Claude Code and agentic workflows.

The session covers how to choose between direct and cloud-provider deployment, which controls apply (including what's new), how to secure agentic work on a user's machine, and why the strongest rollouts start with your internal early adopters.

Featured speakers

  • Dor Fledel

    Product @ Anthropic

  • Belinda Neal

    Managing Director for Financial Services @ Anthropic

  • Isaac Payne

    Enterprise & Solutions Marketing @ Anthropic

What you'll learn

  • How to choose a deployment model: the trade-offs between using Claude directly from Anthropic and using it through your cloud provider, and how each option affects data handling, identity, and the controls you own.

  • The control families that matter, and what's new: identity and access, data governance, audit logging, and admin policy in Claude Enterprise, plus how the security tools you already run can plug in.

  • How successful rollouts scale: why the strongest programs run a scoped beta with internal early adopters, and how to move from chat to Claude Code without losing visibility.
