On demand

Enterprise Transformation with Claude on AWS: Paths to Production

There's no single path to running Claude on AWS. The right one depends on what your compliance team needs, what your engineers already use, and how many people across your company need access. This webinar walks through four ways to get there.

  • Build on Claude Platform on AWS: Access the full Anthropic API, with AWS handling billing and sign-in. Built for teams that want frontier developer features from day one.
  • Build on Claude on Amazon Bedrock: AWS serves Claude and remains the sole data processor, which matters for regulated industries, strict data residency, and VPC-isolated workloads.
  • Roll out Claude Enterprise in AWS Marketplace: The full product with SSO, admin controls, and native integrations, with seats and usage billed through AWS.
  • Deploy Claude Desktop on Amazon Bedrock: The desktop app pointed at your own Bedrock environment, so prompts and outputs stay inside your AWS boundary.
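
One rough way to read the four paths is as two questions: are engineers building on an API or are staff using an app, and must the data stay inside AWS? Here is a minimal sketch, assuming those two questions are enough for a first pass. That simplification is an assumption rather than official guidance, and the Workload type, its fields, suggest_path, and the sample workloads are all hypothetical.

```python
from dataclasses import dataclass


@dataclass(frozen=True)
class Workload:
    """Hypothetical description of a workload; not an Anthropic or AWS type."""

    name: str
    builds_on_api: bool     # True: engineers build on an API. False: staff use an app.
    must_stay_in_aws: bool  # True: data must be processed only inside AWS.


def suggest_path(workload: Workload) -> str:
    """Hypothetical first-pass mapping; assumes two questions decide the path."""
    if workload.builds_on_api:
        # Builders: Bedrock if AWS must be the sole data processor,
        # otherwise the full Anthropic API with AWS billing and sign-in.
        if workload.must_stay_in_aws:
            return "Claude on Amazon Bedrock"
        return "Claude Platform on AWS"
    # App users: the desktop app on Bedrock keeps prompts and outputs in AWS,
    # otherwise the full product with SSO and admin controls.
    if workload.must_stay_in_aws:
        return "Claude Desktop on Amazon Bedrock"
    return "Claude Enterprise in AWS Marketplace"


# Hypothetical workloads at a single company.
workloads = [
    Workload("prototype agent", builds_on_api=True, must_stay_in_aws=False),
    Workload("regulated claims service", builds_on_api=True, must_stay_in_aws=True),
    Workload("company-wide assistant", builds_on_api=False, must_stay_in_aws=False),
]

# Decide per workload, not per company.
plan = {w.name: suggest_path(w) for w in workloads}
for name, path in plan.items():
    print(f"{name}: {path}")
```

Because the sketch decides per workload, these three sample workloads land on three different paths. A real decision would also weigh existing tooling, headcount, and your compliance team's specific requirements.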

Pre-recorded event: This is a rebroadcast of our 16 September session. Anthropic team members will be in the chat live to answer your questions.

Featured speakers

  • Jamal Arif

    Member of Technical Staff @ Anthropic

  • Ayan Ray

    Worldwide Tech Lead for Anthropic Partnership @ AWS

What you’ll learn

  • Which path fits which workload, and why most enterprises end up running more than one

  • What Claude Code looks like live on each path

  • How real customers chose a path, what problems they were solving, and what they shipped

Enterprise transformation with Claude on AWS: Paths to production (APAC rebroadcast) | Claude by Anthropic