On demand

Enterprise Transformation with Claude on AWS: Paths to Production

There's no single path to running Claude on AWS. The right choice depends on what your compliance team requires, what your engineers already use, and how many people across your company need access. This webinar walks through four ways to get there.

  • Build on Claude Platform on AWS: Access the full Anthropic API, with AWS handling billing and sign-in. Built for teams that want frontier developer features from day one.
  • Build on Claude on Amazon Bedrock: AWS serves Claude and remains the sole data processor, which matters for regulated industries, strict data residency requirements, and VPC-isolated workloads.
  • Roll out Claude Enterprise in AWS Marketplace: The full product, including SSO, admin controls, and native integrations, with seats and usage billed through AWS.
  • Deploy Claude Desktop on Amazon Bedrock: The desktop app connected to your own Amazon Bedrock environment, so prompts and outputs stay inside your AWS boundary.
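
One rough way to read these four paths is along two questions: is the workload built by engineers against an API or used by employees as an app, and must its data stay inside your AWS boundary? The sketch below encodes that reading. It is a simplification under those assumptions, not official selection guidance, and every name in it (DeploymentPath, Workload, suggest_path, the two flags, and the sample workloads) is hypothetical.

```python
from dataclasses import dataclass
from enum import Enum


class DeploymentPath(Enum):
    """The four paths described above (hypothetical enum)."""
    PLATFORM = "Claude Platform on AWS"
    BEDROCK = "Claude on Amazon Bedrock"
    ENTERPRISE = "Claude Enterprise in AWS Marketplace"
    DESKTOP = "Claude Desktop on Amazon Bedrock"


@dataclass(frozen=True)
class Workload:
    """Hypothetical workload description, reduced to two yes/no questions."""
    name: str
    builds_on_api: bool     # True: engineers build on it; False: employees use an app
    must_stay_in_aws: bool  # True: data must stay inside the AWS boundary


def suggest_path(workload: Workload) -> DeploymentPath:
    """Assumption: these two flags alone are enough for a first-pass suggestion."""
    if workload.builds_on_api:
        # Bedrock keeps AWS as the sole data processor; otherwise prefer
        # the full Anthropic API with AWS billing and sign-in.
        if workload.must_stay_in_aws:
            return DeploymentPath.BEDROCK
        return DeploymentPath.PLATFORM
    # App users: the desktop app on Bedrock keeps prompts and outputs in AWS;
    # otherwise roll out the full product through Marketplace.
    if workload.must_stay_in_aws:
        return DeploymentPath.DESKTOP
    return DeploymentPath.ENTERPRISE


# Hypothetical workloads for a single company.
workloads = [
    Workload("claims processing", builds_on_api=True, must_stay_in_aws=True),
    Workload("prototype agent", builds_on_api=True, must_stay_in_aws=False),
    Workload("company-wide assistant", builds_on_api=False, must_stay_in_aws=False),
]

plan = {w.name: suggest_path(w) for w in workloads}
for name, path in plan.items():
    print(f"{name}: {path.value}")
```

Because the choice is made per workload rather than per company, these three sample workloads land on three different paths. A real evaluation would also weigh existing engineering tooling and the number of people who need access.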

Featured speakers

  • Jamal Arif

    Member of Technical Staff @ Anthropic

  • Scott Munson

    Member of Technical Staff @ Anthropic

  • Ayan Ray

    Worldwide Tech Lead for Anthropic Partnership @ AWS

What you’ll learn

  • Which path fits which workload, and why most enterprises end up running more than one

  • What Claude Code looks like live on each path

  • How real customers chose a path, what problems they were solving, and what they shipped
