On demand

Evals for AI Agents: How Product Builders Get the Most Out of Every New Model

Join Anthropic's Applied AI team for a session on evaluating AI agents.

Most teams shipping AI agents can't tell whether a new model actually improves their product. The hard part is that today's products aren't single prompts. They're agents that call tools, retrieve context, and take several steps before a customer sees any output, and each step can fail in its own way. We'll show how the teams we work with evaluate agents end to end, decide quickly whether a new model is worth switching to, and stay confident their product performs at the level customers expect.
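
To make the per-step failure idea concrete, here is a minimal sketch, not material from the session, of grading a whole agent run instead of only its final answer. It assumes each run is logged as a trace of tool calls, retrieved document IDs, and an answer. The Trace and Case types, the three checks, and the refund scenario are all hypothetical.

```python
from dataclasses import dataclass


# Assumption: these types and field names are hypothetical, for illustration only.
@dataclass
class Trace:
    tool_calls: list[str]    # tool names, in the order the agent called them
    retrieved_ids: set[str]  # IDs of the documents the agent retrieved
    answer: str              # final text shown to the customer


@dataclass
class Case:
    required_tools: list[str]  # must be called in this order; extra calls are allowed
    required_docs: set[str]    # must all be retrieved
    expected_phrase: str       # must appear in the answer


def called_in_order(required: list[str], calls: list[str]) -> bool:
    """Return True if `required` is a subsequence of `calls`."""
    remaining = iter(calls)
    # `in` consumes the iterator, so each search resumes after the previous match.
    return all(tool in remaining for tool in required)


def grade(trace: Trace, case: Case) -> dict[str, bool]:
    """Score each stage separately so a failure points at a specific step."""
    return {
        "tools": called_in_order(case.required_tools, trace.tool_calls),
        "retrieval": case.required_docs <= trace.retrieved_ids,
        "answer": case.expected_phrase.lower() in trace.answer.lower(),
    }


# Made-up run: the agent promises a refund but never calls the refund tool.
case = Case(["lookup_order", "issue_refund"], {"refund-policy"}, "refund")
trace = Trace(["lookup_order"], {"refund-policy"}, "Your refund is on its way.")
result = grade(trace, case)
print(result)  # {'tools': False, 'retrieval': True, 'answer': True}
```

A check on the answer alone would pass this run. The tool check is what reveals that the refund was never issued.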

You'll see real examples from startups building on Claude and leave with techniques you can put into practice the same week.

Featured speakers

  • Preston Tuggle

    Applied AI @ Anthropic

  • Jimmy Chan

    Applied AI @ Anthropic

What you’ll learn

  • Why single-turn evals miss most of what goes wrong in an AI agent, and what to measure instead

  • How to build a first eval set from real production failures

  • How to decide quickly whether a new model release is worth adopting for your product
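
One possible way to approach the adoption decision, offered as a sketch rather than the method taught in the session, is to run the current and candidate models on the same eval cases and look only at the cases where they disagree. The example assumes one pass/fail result per case and uses an exact two-sided sign test on the disagreements. The compare function, the case IDs, and the results are hypothetical.

```python
from math import comb


def compare(current: dict[str, bool], candidate: dict[str, bool]) -> dict:
    """Hypothetical helper: paired comparison of two models on the same cases."""
    if current.keys() != candidate.keys():
        raise ValueError("both models must be run on the same cases")

    fixed = sorted(c for c in current if candidate[c] and not current[c])
    broken = sorted(c for c in current if current[c] and not candidate[c])

    # Exact two-sided sign test: if the models were equally good, each
    # disagreement would favor either model with probability 1/2.
    n = len(fixed) + len(broken)
    k = min(len(fixed), len(broken))
    tail = sum(comb(n, i) for i in range(k + 1)) / 2**n
    return {"fixed": fixed, "broken": broken, "p_value": min(1.0, 2 * tail)}


# Made-up pass/fail results, for illustration only.
current = {"c1": True, "c2": True, "c3": True, "c4": False,
           "c5": False, "c6": False, "c7": False, "c8": False}
candidate = {"c1": True, "c2": True, "c3": False, "c4": True,
             "c5": True, "c6": True, "c7": True, "c8": False}

report = compare(current, candidate)
print(report)
# {'fixed': ['c4', 'c5', 'c6', 'c7'], 'broken': ['c3'], 'p_value': 0.375}
```

Four fixes against one regression looks promising, but five disagreements are too few to rule out chance, and the broken case is worth reading by hand. A set made only of the current model's failures can show fixes but not regressions, so it likely needs cases that pass today as well.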
