On demand

From Claude Code to an AI-native SDLC

Your engineers already use Claude Code, but code written faster still waits on review queues, change boards and release windows. In this session, Anthropic's Applied AI team shares the path we follow with enterprise engineering organizations, from first use of Claude Code to an AI-native software development lifecycle (SDLC) running in your own environment, under your own controls.

Featured speakers

  • Louis Claxton

    Forward Deployed Engineer, Anthropic

  • Reshmi Krishna

    Applied AI Leader, Anthropic

What you’ll learn

  • How to rate each stage of your development lifecycle separately instead of chasing a single maturity score

  • How to find your real bottleneck by mapping one change from idea to production

  • How to establish a baseline that pairs every speed measure with a quality measure

  • How to run one real feature through the new process in a hands-on workshop
