On demand

The Future of AI at Work: Introducing Cowork

Chat changed how we get answers. Claude Code transformed how developers build software. Now, Cowork brings that same execution power to everyone.

Join Boris Cherny and Mikaela Grace from Anthropic for a look at the future of AI at work, where Claude doesn't just answer questions but does the work alongside you. See live demos of multi-step workflows, learn what "agentic AI" means in practice, and discover how your team can put this technology to use today.

Featured speakers

  • Boris Cherny

    Head of Claude Code, Anthropic

  • Mikaela Grace

    Applied AI, Anthropic

What you’ll learn

  • The Chat → Code → Cowork evolution: Why Cowork exists and what problem it solves

  • What agentic AI actually looks like: The difference between asking questions and getting work done

  • Tangible use cases: Live demos of real workflows, including research synthesis, document creation, and data extraction

  • How to get started: Practical guidance for admins and teams on rolling out Cowork
