On demand

Building the future of AI coding with MCP in VS Code and Claude

Discover how VS Code's full Model Context Protocol (MCP) implementation unlocks powerful AI coding workflows with Claude. This technical deep dive covers the MCP ecosystem and how to build effective MCP servers, with live demonstrations of GitHub Copilot's agent mode powered by Claude.

Featured speakers

  • Theo Chu

    Product Manager, MCP at Anthropic

  • Harald Kirschner

    Principal Product Manager at Microsoft

  • Burke Holland

    Principal Developer Advocate at Microsoft

What you’ll learn

  • The MCP ecosystem, its enterprise applications, and what’s new

  • How to build and use MCP servers effectively

  • How GitHub Copilot agent mode works with Claude and MCP integrations, shown in a live demo

  • Advanced MCP features beyond tools: resources, prompts, and more
