On demand

Getting Started with Claude Design

You don't need to be a designer to build a polished, on-brand deck, one-pager, or prototype. If you have Claude Enterprise, you already have Claude Design. Most teams either don't know when to use it or haven't done the one setup step that makes every output follow their company's brand guidelines. This session covers both, so you can ace your next deliverable.

Featured speakers

  • Dan Gearhardt

    VP of Transformation @ SimpliSafe

  • Katie Hill

    Product Marketing @ Anthropic

What you'll learn

  • When to use Claude Design: where it beats a general chat tool for decks, one-pagers, social graphics, and mockups, and where it doesn't.

  • How to import your design system: the one setup step that keeps every deck, doc, and graphic on brand, with no designer in the loop.

  • How to go from brief to final export: a live workflow from outline to PowerPoint, Google Slides, or your tool of choice.
