Dec 17, 2026 — 5:00 – 6:00 PM PT

Back to Individual Contributor (IC)

Engineering leadership is commonly equated with managing people, and a bigger team is often seen as progress. Earlier this year, Ryan Law took a less common route, moving from Head of Engineering at Grab back to an IC role. It was not his first switch between the two tracks. In this session, he shares how he decided the IC track was right for this stage of his career and what he's still learning about leading as an IC while AI agents fundamentally change how software gets built. You'll leave with a picture of the senior IC role in the AI era and some perspective to help you think through your own path.

Part of the Guest Lecture Series on Engineering Leadership. The speaker's views are their own and don't represent Anthropic.

Featured speakers

  • Ryan Law

    Senior Principal Software Engineer, Grab

What you’ll learn

  • Decide whether a move between IC and manager, in either direction, fits where you are now, drawing on lessons from someone who has switched more than once.

  • See how a senior IC can scale their judgment through AI agents instead of headcount, and how that changes the dynamic between ICs and managers.

  • Learn what good engineering leadership looks like when code is cheap: what to measure, how to review and how to influence without a team under you.
