On demand

How Anthropic and Asana transform work at scale with AI agents

Discover how to transform work at scale with Claude-powered AI agents. Tony Chang, AI Studio Product Lead at Asana, will share Asana's real-world journey from early AI experimentation to production-ready AI systems. Then Janak Sevak, Applied AI at Anthropic, will walk through patterns seen across numerous customer implementations. Learn how AI agents address core enterprise use cases and get actionable guidance on where to start. The session concludes with a live Q&A with both speakers on implementing AI agents at scale.

Featured speakers

  • Tony Chang

    AI Studio Product Lead, Asana

  • Janak Sevak

    Applied AI, Anthropic

What you’ll learn

  • From experimentation to scale - Asana's evolution from early AI prototypes to successful agentic workflows in AI Studio

  • Core value over feature chasing - Why focusing on the value of core use cases beats "AI for AI's sake"

  • Agent architecture in practice - Design patterns that work, such as orchestrator-worker models, and when to use each one

  • Enterprise deployment realities - Infrastructure resilience, compliance pathways, and scaling considerations for global organizations
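
For a feel of the orchestrator-worker pattern named above, here is a minimal sketch, assuming a model is simply a function from prompt to reply. An orchestrator splits a goal into subtasks, workers handle them in parallel, and the orchestrator merges the results. All names (orchestrate, fake_model), the PLAN/WORK/MERGE prompt prefixes, and the worker count are hypothetical; this is not Asana's or Anthropic's implementation.

```python
from concurrent.futures import ThreadPoolExecutor
from typing import Callable

# Assumption: a model is any function that maps a prompt to a text reply.
Model = Callable[[str], str]


def orchestrate(goal: str, model: Model, max_workers: int = 4) -> str:
    """Hypothetical orchestrator: plan, delegate to workers, then merge."""
    # 1. The orchestrator asks for a plan, assumed to be one subtask per line.
    plan = model(f"PLAN: {goal}")
    subtasks = [line.strip() for line in plan.splitlines() if line.strip()]

    # 2. Workers run the subtasks concurrently; map keeps results in plan order.
    with ThreadPoolExecutor(max_workers=max_workers) as pool:
        results = list(pool.map(lambda task: model(f"WORK: {task}"), subtasks))

    # 3. The orchestrator combines the worker outputs into one answer.
    return model("MERGE: " + "\n".join(results))


def fake_model(prompt: str) -> str:
    """Hypothetical stand-in for a real model call, with canned behavior."""
    kind, _, body = prompt.partition(": ")
    if kind == "PLAN":
        return f"research {body}\ndraft {body}"
    if kind == "WORK":
        return f"done: {body}"
    return " | ".join(body.splitlines())


print(orchestrate("launch plan", fake_model))
# done: research launch plan | done: draft launch plan
```

In this sketch the subtasks come from the model's plan at run time rather than from a fixed pipeline, which tends to suit work whose steps are not known in advance.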
