Jan 20, 2027 — 11:00 AM – 12:00 PM PT

How Anthropic secures its agents

Giving an agent real access means planning for three risks: overreach, hijacking, and misuse. Human approval alone won't catch all of them, so Anthropic starts from a harder assumption: any single layer of defense can fail.

Join John Lopus and Liam Plambeck for a look at how we put that assumption into practice, both in our products and in our own engineering, where Claude writes most of the code we merge. We'll walk through the three layers we stack: the model and its safeguards, the controls you run, and monitoring. Then we'll turn those layers into concrete steps you can apply to your own agents.
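
One way to picture stacked layers is a chain of independent checks where any one can stop an action. This is a minimal sketch, not Anthropic's implementation: the action fields, the three layer functions, and the rate threshold are all hypothetical.

```python
from typing import Callable

# Assumption: an action is a plain dict, and each layer returns True to allow it.
Layer = Callable[[dict], bool]


def allowed(action: dict, layers: list[Layer]) -> bool:
    """Allow an action only if every layer approves it."""
    for layer in layers:
        try:
            if not layer(action):
                return False  # any single layer can veto
        except Exception:
            return False  # a broken layer denies instead of waving the action through
    return True


# Hypothetical stand-ins for the three layers.
def model_safeguard(action: dict) -> bool:
    return not action["flagged_by_model"]


def operator_control(action: dict) -> bool:
    return action["tool"] in {"read_file", "run_tests"}


def monitoring(action: dict) -> bool:
    return action["calls_last_minute"] <= 30  # illustrative threshold


LAYERS = [model_safeguard, operator_control, monitoring]

# The model layer misses this action, but the operator's tool list still blocks it.
missed = {"flagged_by_model": False, "tool": "delete_repo", "calls_last_minute": 1}
print(allowed(missed, LAYERS))  # False
```

In practice, monitoring often detects problems after the fact rather than blocking them inline; it appears as a veto here only to keep the sketch short.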

What you’ll learn

  • Contain the blast radius: use sandboxes, egress allowlists, and single-purpose agent identities to limit what an agent can do, whatever it's told.

  • Review at agent speed: tier code by risk, run narrow and independent review agents, and save human review for what matters most.

  • Earn trust in automation: pilot new reviewers in shadow mode, red-team them, and sample their approvals.

  • See what your agents do: send every agent action to your security information and event management (SIEM) system and treat unusual behavior as insider risk.
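
The containment and visibility ideas can be sketched together: a single-purpose identity, an egress allowlist, and a log record for every decision. This is a rough illustration under stated assumptions, not Anthropic's setup. The identity fields, tool and host names, and log format are hypothetical, and `emit` stands in for whatever forwards events to your SIEM.

```python
import json
from dataclasses import dataclass
from datetime import datetime, timezone
from typing import Callable
from urllib.parse import urlsplit


@dataclass(frozen=True)
class AgentIdentity:
    """Hypothetical single-purpose identity with a fixed set of grants."""
    name: str
    tools: frozenset[str]
    egress_hosts: frozenset[str]


def authorize(agent: AgentIdentity, tool: str, url: str,
              emit: Callable[[str], None]) -> bool:
    """Check one outbound action against the agent's grants and log the result."""
    parts = urlsplit(url)
    if tool not in agent.tools:
        reason = "tool_not_granted"
    elif parts.scheme != "https" or parts.hostname not in agent.egress_hosts:
        # Exact hostname match, so lookalike suffixes and user@host tricks fail.
        reason = "egress_blocked"
    else:
        reason = "ok"

    # Log allowed and denied actions alike (assumed JSON format).
    emit(json.dumps({
        "time": datetime.now(timezone.utc).isoformat(),
        "agent": agent.name,
        "tool": tool,
        "host": parts.hostname,
        "result": reason,
    }))
    return reason == "ok"


# Hypothetical agent that may only fetch pages from one host.
docs_bot = AgentIdentity("docs-bot", frozenset({"http_get"}),
                         frozenset({"docs.example.com"}))
events: list[str] = []  # stand-in for a SIEM forwarder
print(authorize(docs_bot, "http_get", "https://docs.example.com/a", events.append))  # True
print(authorize(docs_bot, "http_get", "https://evil.example.net/", events.append))   # False
```

The check never reads the prompt, so it holds whatever the agent is told. It also needs to run outside the agent's reach, such as in a proxy or at the sandbox's network boundary, and be applied to redirects too.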
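
The review ideas (risk tiers, independent reviewers, shadow mode, and sampled approvals) might fit together roughly like this. It's a sketch under assumptions rather than Anthropic's pipeline: the path prefixes, change fields, reviewer functions, outcome names, and 5% sample rate are all made up for illustration.

```python
import random
from typing import Callable

Reviewer = Callable[[dict], bool]  # returns True to approve a change

# Assumption: risk is tiered by which paths a change touches.
HIGH_RISK_PREFIXES = ("auth/", "payments/", "infra/")


def risk_tier(paths: list[str]) -> str:
    return "high" if any(p.startswith(HIGH_RISK_PREFIXES) for p in paths) else "low"


def route(change: dict, reviewers: list[Reviewer], shadow: list[Reviewer],
          shadow_log: list, sample_rate: float = 0.05) -> str:
    """Decide what happens to a change."""
    # Shadow reviewers are recorded for later comparison but never affect the outcome.
    for reviewer in shadow:
        shadow_log.append((change["id"], reviewer.__name__, reviewer(change)))

    # Each trusted reviewer judges the change on its own; one rejection is enough.
    if not all(reviewer(change) for reviewer in reviewers):
        return "changes_requested"

    # High-risk code, or code no agent reviewed, always goes to a person.
    if not reviewers or risk_tier(change["paths"]) == "high":
        return "human_review"

    # Audit a random share of approvals; OS randomness keeps the draw unpredictable.
    if random.SystemRandom().random() < sample_rate:
        return "human_audit"
    return "approved"


# Hypothetical narrow reviewers, each with one job.
def no_private_keys(change: dict) -> bool:
    return "BEGIN PRIVATE KEY" not in change["diff"]


def small_diff(change: dict) -> bool:
    return len(change["diff"].splitlines()) <= 200


shadow_log: list = []
change = {"id": "c1", "paths": ["auth/login.py"], "diff": "+ check_token()"}
print(route(change, [no_private_keys], [small_diff], shadow_log))  # human_review
```

Comparing the shadow log against human decisions gives you evidence for whether a new reviewer is ready to be trusted.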
