On demand

How Anthropic works with Claude Tag in Slack

Anthropic has run on @Claude in Slack for the past year. Claude now opens roughly 65% of our pull requests and sits in channels across engineering, GTM, support, and data science. In this session, the people who built and use Claude Tag show exactly how they work with it, including the channels it lives in and the prompts they use.

Featured speakers

  • Cat Wu

    Head of Product, Claude Code @ Anthropic

  • Alexander Bricken

    Member of Technical Staff @ Anthropic

What you’ll learn

  • How Claude Tag works in practice: a live demo of tagging in a thread, ambient triage, and long-running tasks that report back when done

  • Which channels and workflows Anthropic teams use every day across engineering, data science, and GTM

  • What Claude can and can't see: a deep dive into permissions and the agent-identity model