On demand

How Anthropic's marketing team uses Claude Cowork

Austin Lau from Anthropic's growth team shares how he decides which tasks belong in Cowork and which belong in chat, then demos three of the workflows he runs in Cowork every week: a morning briefing, a Google Ads search term audit, and a live reporting dashboard.

Featured speakers

  • Austin Lau

    Growth Marketing, Anthropic

  • Emily Holman

    Product Marketing, Anthropic

What you’ll learn

  • A scheduled morning briefing that pulls from Slack, Gmail, and your ad platforms overnight, so the day's priorities are waiting for you when you sit down.

  • A search term audit that mines your Google Ads account, flags candidate negative keywords with the reasoning behind each one, and waits for your approval before changing anything.

  • A live reporting dashboard, with drill-downs by channel, that your team opens instead of re-pulling numbers.

  • Practical answers on connectors, scheduling, and getting workflows like these running on your own accounts.
