On demand

How Anthropic’s sales team run their week with Cowork

Two members of Anthropic’s sales team, Travis Bryant (Head of US Mid-Market GTM) and Brittney Tong (Growth Account Executive), walk through some of the Claude Cowork workflows they use every week. You’ll see a daily briefing that assembles your data before your first meeting, a Friday forecast pulled from Salesforce and BigQuery in the format leadership already expects, and an overnight workflow that scored 4,000 accounts so account executives (AEs) knew where to focus.

Featured speakers

  • Travis Bryant

    Head of US Mid-Market GTM @ Anthropic

  • Brittney Tong

    Growth GTM @ Anthropic

What you’ll learn

  • How to set up Cowork for sales: the connectors, context, and skills to wire up so Claude knows your pipeline, your accounts, and the report formats your leadership expects.

  • Three workflows to take back your week: a daily prep briefing, a Friday forecast pulled from Salesforce and BigQuery, and an overnight account-scoring routine that produces an interactive dashboard your reps can prospect from.

  • How to stay in control: plain-language prompts and human approval on every send, while Salesforce and your data warehouse remain the systems of record.
