On demand

Plan First, Ship Faster: How CodeRabbit Built Agent Orchestration on Claude

AI coding tools have helped engineering teams ship faster, but faster doesn't mean aligned. CodeRabbit saw this firsthand across millions of code reviews: AI-generated code produces 1.7x more issues than human-written code, and most of those issues trace back to misalignment between what the developer meant and what the agent built. To close that gap, CodeRabbit built an orchestration layer on Claude that moves the hard decisions upstream, turning vague requirements into structured, reviewable plans before coding agents start executing.

Join David Loker, VP of AI at CodeRabbit, for a live look at how that system works and what builders can learn from the architecture.
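
To make "moving the hard decisions upstream" concrete, here is a minimal sketch of a reviewable plan with a gate in front of execution. The Plan record, its field names, the blockers helper, and the sample requirement are all hypothetical, chosen for illustration rather than taken from CodeRabbit's system.

```python
from dataclasses import dataclass, field


@dataclass
class Plan:
    """Hypothetical plan record; the fields are assumptions, not CodeRabbit's schema."""
    requirement: str
    acceptance_criteria: list[str] = field(default_factory=list)
    open_questions: list[str] = field(default_factory=list)
    approved: bool = False  # set by a human reviewer


def blockers(plan: Plan) -> list[str]:
    """Hypothetical gate: list every reason a coding agent should not start yet."""
    reasons = []
    if not plan.acceptance_criteria:
        reasons.append("no acceptance criteria")
    # Each unanswered question is a decision the agent would otherwise guess at.
    reasons.extend(f"unresolved: {q}" for q in plan.open_questions)
    if not plan.approved:
        reasons.append("not approved")
    return reasons


# A vague requirement (made up for this example) starts out blocked.
draft = Plan("Make search faster", open_questions=["Which endpoint?"])
print(blockers(draft))
# ['no acceptance criteria', 'unresolved: Which endpoint?', 'not approved']

# Once intent is pinned down and reviewed, nothing blocks execution.
reviewed = Plan(
    "Make search faster",
    acceptance_criteria=["Repeated queries are served from a cache"],
    approved=True,
)
print(blockers(reviewed))  # []
```

Returning reasons instead of a yes/no answer tells the developer which decisions are still open, at a point where changing course means editing a plan rather than reworking code.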

Featured speakers

  • David Loker

    VP of AI @ CodeRabbit

  • Brittney Tong

    Growth GTM @ Anthropic

  • Ethan Dixon

    Applied AI @ Anthropic

What you’ll learn

  • Why the biggest cost of AI-assisted development isn't tokens or model quality, but rework from misaligned intent

  • How CodeRabbit's planning agent decomposes issues into structured plans and validates them before handing off to coding agents

  • A practical framework for building orchestration patterns into your own agent workflows
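
The decompose, validate, hand off pattern in the list above can be sketched as follows. Step, validate, orchestrate, the specific checks, and the dependency-ordered handoff are assumptions for illustration, not CodeRabbit's implementation; the two stub functions stand in for calls to a planning agent and a coding agent.

```python
from dataclasses import dataclass
from graphlib import CycleError, TopologicalSorter
from typing import Callable


@dataclass(frozen=True)
class Step:
    """Hypothetical unit of work produced by a planning agent."""
    name: str
    done_when: str  # acceptance check for this step
    depends_on: tuple[str, ...] = ()


def validate(steps: list[Step]) -> list[str]:
    """Assumed structural checks; returns an empty list when the plan passes."""
    errors = []
    if not steps:
        errors.append("empty plan")
    names = {s.name for s in steps}
    if len(names) != len(steps):
        errors.append("duplicate step names")
    for s in steps:
        if not s.done_when.strip():
            errors.append(f"{s.name}: no acceptance check")
        errors.extend(
            f"{s.name}: unknown dependency {d}" for d in s.depends_on if d not in names
        )
    try:
        # prepare() raises CycleError if the dependencies form a loop.
        TopologicalSorter({s.name: s.depends_on for s in steps}).prepare()
    except CycleError:
        errors.append("dependency cycle")
    return errors


def orchestrate(
    issue: str,
    planner: Callable[[str], list[Step]],
    coding_agent: Callable[[Step], str],
) -> list[str]:
    """Plan, validate, then run each step after the steps it depends on."""
    steps = planner(issue)
    errors = validate(steps)
    if errors:
        # Stop before any coding agent runs.
        raise ValueError("; ".join(errors))
    by_name = {s.name: s for s in steps}
    graph = {s.name: s.depends_on for s in steps}
    return [coding_agent(by_name[n]) for n in TopologicalSorter(graph).static_order()]


def stub_planner(issue: str) -> list[Step]:
    """Hypothetical stand-in that ignores the issue and returns a fixed plan."""
    return [
        Step("tests", "new tests pass", ("endpoint",)),
        Step("endpoint", "route returns the new field", ("schema",)),
        Step("schema", "migration applies cleanly"),
    ]


def stub_coding_agent(step: Step) -> str:
    """Hypothetical stand-in that only reports which step it received."""
    return f"done: {step.name}"


results = orchestrate("Add a display name", stub_planner, stub_coding_agent)
print(results)  # ['done: schema', 'done: endpoint', 'done: tests']
```

These checks only catch structural faults in a plan. Whether the plan matches what the developer meant still needs a review step.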
