On demand

How Cursor is pioneering new coding frontiers with Claude Opus 4

Hear how Cursor is transforming software development with its AI code editor, powered by frontier models like Claude Opus 4. This technical deep dive covers how Cursor optimizes Claude’s performance and best practices for building AI agents, along with live demos and expert insights on getting the most from Claude Opus 4.

Featured speakers

  • Dianne Penn

    Head of Product Management (Research) at Anthropic

  • David Hershey

    Member of Technical Staff at Anthropic

  • Aman Sanger

    Co-Founder and CTO at Cursor

What you’ll learn

  • How to get the most from Claude Opus 4

  • How advanced planning and coding work in Cursor with Claude Opus 4, shown through live demonstrations

  • Technical strategies for optimizing Claude’s performance

  • Prompt engineering best practices for coding
