On demand

How finance teams use Claude Cowork

Watch Claude take on the finance work that eats up your close and your quarter. We’ll show how FP&A and controllership teams (including Anthropic’s own finance team!) are using Claude Cowork across forecasting, variance analysis, close, and consolidations, and we’ll answer your questions about what rolling it out actually looks like.

Featured speakers

  • Lisa To

    Head of Finance Systems and Transformation Office @ Anthropic

  • Tim Ross

    Finance AI Product Lead @ Anthropic

What you’ll learn

  • A hands-on demo of Cowork working through real finance artifacts: rolling forecast updates, variance commentary, flux analysis, and board-packet assembly

  • Where Cowork fits in a finance workflow: handling first-pass narrative and supporting schedules so your team’s time goes to the judgment calls that need a human

  • How Anthropic’s own finance team uses Cowork

  • Practical answers on data handling, controls, audit trails, and the rollout questions your IT team and Controller will raise
