On demand

How legal teams can get started with Claude

In 45 minutes, Robert Mahari will show you how Claude supports legal work, from contract review to research and drafting. See how ready-to-use artifacts help your team get started quickly, and how Claude works in the tools your team already uses, like Word and Outlook. Bring your questions for live Q&A.

Featured speakers

  • Robert Mahari

    Head of Claude for Legal, Anthropic

What you’ll learn

  • Where Claude fits in legal work – See Claude take the first pass at contract review, research, and drafting, working from the systems your teams already use.

  • Start from a ready-made legal artifact – Open an interactive tool built for a specific task, like playbook review or a citation check. Try the built-in example, then add your own documents and share it with colleagues.

  • How Claude works in Word and Outlook – Review counterparty paper with tracked changes in Word, then draft the reply in Outlook.

Transform how your organization operates with Claude