On demand

How legal teams put Claude to work

Over the last few months, in-house legal teams and law firms have put Claude Cowork to work on the document tasks that eat the week: contract review, redlining, extraction, and drafting. What's emerged is a clearer picture of what AI adoption actually looks like in legal: where it sticks, where it stalls, and what separates the teams getting real leverage from the ones still piloting.

This session zooms out from the day-to-day.

We'll look at what's changed recently, including new customer results, what leading firms and in-house teams are building next, and how the legal tech ecosystem is evolving around frontier AI.

Featured speakers

  • Mark Pike

    Legal Counsel @ Anthropic

  • Harry Liu

    Applied AI @ Anthropic

What you’ll learn

  • What "good" looks like for legal AI adoption today, with examples from firms and in-house teams getting real leverage

  • Where the workflow expands next: beyond contract review into research, eDiscovery, matter management, and more

  • How to plan for the next 12 months, whether you're a general counsel (GC), a legal ops leader, or a builder in legal tech
