Nov 18, 2026, 12:00 – 1:00 PM PT

How the Claude Code team does code review

When agents write the code, pull requests pile up faster than anyone can read them.

In this session, Morgan Westlee Lunt, PM on Claude Code, walks through how Anthropic cut its revert rate by more than 40% even as merged pull requests more than doubled. Most of the reading moved to machines, and human attention focused on where the risk is.

We’ll cover each layer of the review process, where humans stay in the loop, and how to adopt these practices on your team.

Featured speaker

  • Morgan Lunt

    Claude Code @ Anthropic

What you’ll learn

  • How to verify work before a pull request exists, with checks Claude can run and a fresh-context review of the diff

  • How to tune AI code review with CLAUDE.md and REVIEW.md so findings stay accurate and review rounds converge

  • How to scale human approval by risk, with tiers set by the change rather than the author

  • How to turn past incidents and reverts into an eval that improves your reviewer over time

  • How to measure human review time, with revert and incident rates as the guardrail
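
To make the third topic concrete, here is a minimal sketch of what "tiers set by the change rather than the author" could look like. It is not the Claude Code team's implementation: the three tiers, path patterns, size threshold, approval counts, and every name in the code are hypothetical assumptions chosen for illustration.

```python
from dataclasses import dataclass
from enum import IntEnum
from fnmatch import fnmatchcase


class Tier(IntEnum):
    """Hypothetical risk tiers; a higher value means more human review."""
    LOW = 1
    MEDIUM = 2
    HIGH = 3


# Assumed patterns and threshold; a real team would pick its own.
# With fnmatchcase, "*" also matches "/", so nested files are covered.
SENSITIVE_PATHS = ("auth/*", "billing/*", "migrations/*")
LOW_RISK_PATHS = ("docs/*", "tests/*")
LARGE_DIFF_LINES = 400

# Assumed number of human approvals required per tier.
REQUIRED_APPROVALS = {Tier.LOW: 0, Tier.MEDIUM: 1, Tier.HIGH: 2}


@dataclass(frozen=True)
class Change:
    """Hypothetical summary of a diff. It deliberately has no author field."""
    paths: tuple[str, ...]
    lines_changed: int


def matches_any(path: str, patterns: tuple[str, ...]) -> bool:
    """Return True if the path matches at least one glob pattern."""
    return any(fnmatchcase(path, pattern) for pattern in patterns)


def risk_tier(change: Change) -> Tier:
    """Assign a tier using only properties of the change itself."""
    # A single sensitive file puts the whole change in the top tier.
    if any(matches_any(p, SENSITIVE_PATHS) for p in change.paths):
        return Tier.HIGH
    # A change is low risk only if every touched file is low risk.
    if all(matches_any(p, LOW_RISK_PATHS) for p in change.paths):
        return Tier.LOW
    # Remaining changes are escalated when the diff is large.
    if change.lines_changed > LARGE_DIFF_LINES:
        return Tier.HIGH
    return Tier.MEDIUM


def approvals_needed(change: Change) -> int:
    """Map a change to the number of human approvals it requires."""
    return REQUIRED_APPROVALS[risk_tier(change)]
```

Because the change record carries no author, the same diff gets the same tier whether a person or an agent wrote it.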
