On demand

How to control costs and show ROI for Claude Code on Google Cloud

Teams running Claude Code at scale eventually face the same two questions: what is this costing us, and are the results worth the investment? This technical webinar shows you how to answer both. We'll configure the Claude apps gateway on Google Cloud to govern spend and access, then turn the data it produces into a business case that holds up under scrutiny.

Featured speakers

  • Roy Arsan

    Applied AI, Anthropic

  • Ivan Nardini

    Developer Relations Engineer (AI/ML), Google Cloud

What you’ll learn

  • How to show the return on your investment in Claude Code on Google Cloud by connecting usage data to productivity signals like commits, pull requests, and cost per commit.

  • How to measure AI adoption across your organization, including active developers, session counts, and how teams use skills and plugins.

  • How to apply best practices for controlling AI costs, including spend caps by user, team, and organization, as well as centrally enforced model access rules.

  • How to keep cost and access data accurate at the infrastructure level, so the numbers you report reflect what's happening in every developer's session.
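
To make these metrics concrete, here is a minimal sketch of how active developers, session counts, cost per commit, and spend caps could be computed from per-session usage data. The Session record, its fields, the function names, and all sample figures are hypothetical assumptions for illustration; they are not the gateway's actual schema or real results.

```python
from collections import defaultdict
from dataclasses import dataclass


@dataclass(frozen=True)
class Session:
    """Hypothetical per-session record (assumed fields, not the gateway's schema)."""
    user: str
    team: str
    cost_usd: float
    commits: int  # assumes commits were already attributed to this session


def usage_report(sessions):
    """Summarize adoption and cost per commit over one reporting period."""
    total_cost = sum(s.cost_usd for s in sessions)
    total_commits = sum(s.commits for s in sessions)
    return {
        "active_developers": len({s.user for s in sessions}),
        "sessions": len(sessions),
        "total_cost_usd": total_cost,
        # Undefined when nothing was committed, so report None instead of dividing by zero.
        "cost_per_commit_usd": total_cost / total_commits if total_commits else None,
    }


def over_cap(sessions, caps):
    """Return the (scope, name) keys whose total spend exceeds their cap."""
    spend = defaultdict(float)
    for s in sessions:
        # Each session counts toward its user, its team, and the whole organization.
        spend[("user", s.user)] += s.cost_usd
        spend[("team", s.team)] += s.cost_usd
        spend[("org", "all")] += s.cost_usd
    return sorted(key for key, cap in caps.items() if spend.get(key, 0.0) > cap)


# Made-up sample data and caps, for illustration only.
sample = [
    Session("alice", "platform", 12.0, 3),
    Session("alice", "platform", 8.0, 1),
    Session("bob", "mobile", 10.0, 2),
]
caps = {("user", "alice"): 15.0, ("team", "mobile"): 25.0, ("org", "all"): 100.0}

print(usage_report(sample))    # cost per commit is 30.0 / 6 = 5.0
print(over_cap(sample, caps))  # [('user', 'alice')]
```

The sketch divides total cost by total commits rather than averaging per-session ratios, so sessions that produce no commits still count toward cost. It only reports overages after the fact; blocking spend as it happens would need central enforcement.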
