On demand

How to control costs and show ROI for Claude Code on Google Cloud

Teams running Claude Code at scale eventually face the same two questions: what is this costing us, and are the results worth the investment? This technical webinar shows you how to answer both. We'll configure the Claude apps gateway on Google Cloud to govern spend and access, then turn the data it produces into a business case that holds up under scrutiny.

Pre-recorded event: This is a rebroadcast of our 1 September session. Anthropic team members will be in the chat live to answer your questions.

Featured speakers

  • Roy Arsan

    Applied AI, Anthropic

  • Ivan Nardini

    Developer Relations Engineer (AI/ML), Google Cloud

What you’ll learn

  • How to show the return on your investment in Claude Code on Google Cloud by connecting usage data to productivity signals like commits, pull requests, and cost per commit.

  • How to measure AI adoption across your organization, including active developers, session counts, and how teams use skills and plugins.

  • How to apply best practices for controlling AI costs, including spend caps by user, team, and organization, plus centrally enforced model access rules.

  • How to keep cost and access data accurate at the infrastructure level, so the numbers you report reflect what's happening in every developer's session.
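
To make these metrics concrete, here is a minimal sketch of how per-session usage data could roll up into active developers, session counts, and cost per commit, and how spend could be compared against caps by user, team, and organization. The Session fields, the function names, the cap format, and all sample values are hypothetical assumptions for illustration, not the gateway's actual schema, configuration, or enforcement logic.

```python
from collections import defaultdict
from dataclasses import dataclass


@dataclass(frozen=True)
class Session:
    # Assumption: hypothetical record shape, not the gateway's real schema.
    user: str
    team: str
    cost_usd: float
    commits: int


def summarize(sessions):
    """Roll session records up into adoption and productivity metrics."""
    total_cost = sum(s.cost_usd for s in sessions)
    total_commits = sum(s.commits for s in sessions)
    return {
        "active_developers": len({s.user for s in sessions}),
        "sessions": len(sessions),
        # Cost per commit is undefined when nothing was committed.
        "cost_per_commit": total_cost / total_commits if total_commits else None,
    }


def caps_reached(sessions, caps):
    """Return every (scope, name) pair whose spend is at or above its cap."""
    spend = defaultdict(float)
    for s in sessions:
        # Each session counts toward its user, its team, and the whole org.
        spend[("user", s.user)] += s.cost_usd
        spend[("team", s.team)] += s.cost_usd
        spend[("org", "all")] += s.cost_usd
    return sorted(key for key, cap in caps.items() if spend[key] >= cap)


# Assumption: made-up sample sessions and caps, for illustration only.
sessions = [
    Session("ana", "platform", 12.0, 3),
    Session("ana", "platform", 8.0, 1),
    Session("ben", "platform", 6.0, 2),
    Session("chen", "data", 4.0, 0),
]
caps = {("user", "ana"): 20.0, ("team", "platform"): 30.0, ("org", "all"): 100.0}

print(summarize(sessions))           # 3 developers, 4 sessions, 5.0 per commit
print(caps_reached(sessions, caps))  # [('user', 'ana')]
```

In this sketch, sessions that produce no commits still count toward total cost, so cost per commit reflects all spend rather than only the sessions that shipped code.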
