On demand

How to Roadmap with Decisions Rather Than Dates

Many of the "best practices" of engineering leadership were built around managing dates, timelines and priorities. However, as AI harnesses have improved over the past two years, it has become increasingly possible to lead in a new way: running a roadmap constrained by decisions rather than dates. In this session, we'll discuss how to move toward operating as a decision-constrained engineering organization.

This session is part of the Guest Lecture: Leadership in Engineering series. Views expressed are the speakers' own, not Anthropic's.

Featured speakers

  • Will Larson

    CTO @ Imprint

What you’ll learn

  • How to empower small teams by using AI discovery to reduce handoffs

  • How to minimize cross-functional approval gates with clear, automatable interfaces, such as Linear issues that an internal harness resolves automatically

  • How to eliminate most open decisions through rapid prototyping and feature flagging

  • How to escalate quickly when these tools don't suffice
