On demand

How Warp builds self-improving agents on Claude

Most teams deploy an agent, watch it work, and move on. Warp built something different: agents that study how your team corrects them and rewrite their own skills to do better next time.

Join Warp founder Zach Lloyd and Anthropic’s Applied AI team for a technical look at self-improvement loops: how to capture human feedback signals, turn them into skill updates, and expand agents from one-off helpers into systems whose gains compound across your org. Live demos include Warp’s PR review agent and the social listening bot Warp uses to bring agentic workflows into community management.

Featured speakers

  • Carly Ryan

    Applied AI @ Anthropic

  • Tina Karraz

    Growth AE @ Anthropic

  • Zach Lloyd

    Founder & CEO @ Warp

What you’ll learn

  • From one-off to org-wide: How to take a single agent use case and turn it into a repeatable automation pattern across teams

  • Self-improvement loops with skills: Using skills as the substrate for agents to capture, review, and learn from human feedback

  • Deep dives into the PR review agent and social listening: Developer-focused walkthroughs of how Warp’s agent refines its own review criteria over time

  • Frameworks you can steal: Warp’s approach to evaluating feedback signals and deciding what the agent should learn vs. ignore
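
To make the capture, review, and learn loop concrete, here is a minimal sketch of one way it could work. It is not Warp’s implementation. It assumes a skill is a plain list of rules and that each human correction has already been condensed into a one-line lesson. The names (Correction, propose_updates, apply_updates), the sample data, and the "at least two reviewers agree" filter are all hypothetical.

```python
from collections import defaultdict
from dataclasses import dataclass


@dataclass(frozen=True)
class Correction:
    """One piece of human feedback (hypothetical schema)."""
    reviewer: str
    lesson: str  # Assumption: already condensed to a one-line rule.


def propose_updates(corrections, skill_rules, min_reviewers=2):
    """Return lessons worth learning; ignore one-off or already known ones."""
    # Track distinct reviewers so one person repeating a point counts once.
    reviewers_by_lesson = defaultdict(set)
    for correction in corrections:
        reviewers_by_lesson[correction.lesson].add(correction.reviewer)

    # Assumption: agreement across reviewers separates signal from taste.
    return [
        lesson
        for lesson, reviewers in reviewers_by_lesson.items()
        if len(reviewers) >= min_reviewers and lesson not in skill_rules
    ]


def apply_updates(skill_rules, proposals, approve):
    """Return a new rule list extended with the proposals that pass review."""
    return skill_rules + [lesson for lesson in proposals if approve(lesson)]


# Hypothetical sample data for a PR review skill.
skill = ["Flag missing tests"]
feedback = [
    Correction("ana", "Skip style nits the linter already catches"),
    Correction("ben", "Skip style nits the linter already catches"),
    Correction("ana", "Prefer shorter variable names"),
    Correction("ana", "Prefer shorter variable names"),
    Correction("ben", "Flag missing tests"),
    Correction("cy", "Flag missing tests"),
]

proposals = propose_updates(feedback, skill)
# The lambda stands in for a human approving each proposed change.
updated_skill = apply_updates(skill, proposals, approve=lambda lesson: True)
print(updated_skill)
# ['Flag missing tests', 'Skip style nits the linter already catches']
```

Splitting proposal from approval keeps a review step between raw feedback and the skill, so one reviewer’s preference does not silently become a team-wide rule.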
