On demand

Inside Claude for Financial Advisors

Most advisors spend more of their week preparing for and following up on client meetings than sitting with clients. A single client review can mean pulling information from the CRM, the custodian, portfolio reporting, the financial plan and the last meeting’s notes, then logging every follow-up by hand.

Claude for Financial Advisors connects Claude to the tools your firm already runs on, with ready-made workflows for meeting prep, follow-ups, CRM updates and compliance checks. Claude does the heavy lifting. You give the advice. Join us for a walkthrough of how it works and how to get your firm started, including details on a one-time usage credit for advisory firms that set up a new Claude Enterprise plan by September 30.

Featured speakers

  • Belinda Neal

    Managing Director for Financial Services @ Anthropic

  • Peter Nolan

    Head of Asset & Wealth Management @ Anthropic

  • Drew Parker

    Financial Services Lead @ Anthropic

What you’ll learn

  • How Claude pulls information from your CRM, custodian, portfolio reporting and meeting notes to prep a client review

  • How Claude drafts follow-ups, CRM updates and compliance checks for you to review and approve

  • Which of your firm’s tools connect today, and how guided setup gets your team up and running

  • The controls regulated firms need: advisor approval on every action, audit trails and no training on your clients’ data
