On demand

Mastering Async Agents: Production Insights from Cognition Labs

Join Cognition and Anthropic for an exclusive technical deep dive into async agents. Learn how Cognition, maker of the AI software engineer Devin, uses Claude to deploy agents that work independently on complex tasks, enabling new workflows in which developers act as supervisors rather than hands-on coders. This session goes beyond theory to show real implementations, architectural decisions, and practical lessons from building async agent systems for production.

Featured speakers

  • Jeremy Hadfield

    Applied AI at Anthropic

  • Walden Yan

    Co-founder at Cognition

What you’ll learn

  • Async agent workflows - The different modes of using async agents and when to apply each one

  • Technical architecture insights - A behind-the-scenes look at integrating Claude 4 for reliable async operations

  • Practical implementation guidance - Real demos showing task definition, collaboration patterns, and monitoring

  • Usage patterns and best practices - Lessons learned from production deployments
