Oct 13, 2026 — 12:00 – 12:45 PM PT

Measuring AI Fluency at Your Organization

You've rolled out AI, and leadership wants to know if it's working. But seat counts and logins don't tell you whether your people are actually getting good at using it.

Join Anthropic's Kristen Swanson for a practical look at how to measure AI Fluency across your organization: what to track beyond usage, how to collect that data without a huge lift, and what good looks like.

Featured speakers

  • Kristen Swanson

    Head of AI Fluency @ Anthropic

  • Shannon McNeil

    Customer Success @ Anthropic

  • Brittney Pelfrey

    Customer Success @ Anthropic

What you’ll learn

  • What AI Fluency is and why usage numbers alone don't capture it

  • A simple framework for measuring it: mindsets, access, and task success

  • Lightweight ways to start collecting this data in your own environment

  • How to turn what you find into an enablement plan
