Dec 17, 2026, 11:00 AM – 12:00 PM PT

Meet Claude Duet: Your Proactive Agent for Work

Work has a new rhythm. Meet Claude Duet, an app for busy professionals where Claude acts as a proactive agent and comes to you first. In this live session, the team that built it shows how Claude knows what needs your attention and keeps work moving without constant prompting.

You’ll see the latest capabilities we’ve added since the research preview, powered by our best models for knowledge work. We’ll also walk through how to use Claude Duet alongside other Claude products, then wrap up with live Q&A.

This session is for anyone with a lot on their plate who wants to make room for their best work. No technical background needed.

Featured speakers

  • Karan Ahuja

    Head of Product, Claude Duet, Anthropic

  • Gabe Mulley

    Member of Technical Staff, Anthropic

  • Nicole Zhang

    Product Marketing, Anthropic

What you’ll learn

  • What a proactive agent is, and how Claude Duet differs from the Claude app

  • What a day with Claude Duet looks like, from the morning brief and Tasks tab to one continuous message thread

  • How Claude Duet has evolved since the research preview: better follow-through, smarter check-ins and suggested tasks, and deeper integration across Claude products

  • How you stay in control with decision cards, standing rules, and browser handoff
