On demand

Modernizing Legacy Code with Claude Code

Most modernization programs stall before the new system ships. Legacy code is poorly documented, the people who wrote it have moved on, and just understanding what the code does can cost more than rewriting it.

AI coding agents change that. Join Anthropic's Applied AI and Claude Code teams for live demos of Claude Code modernizing real codebases, including a COBOL-to-Java migration and a Java 8 to Java 17 upgrade of roughly 500,000 lines of code. We'll look inside the code modernization plugin, share lessons from enterprise modernization programs, and show you how to get started on your own code.

Featured speakers

  • Belinda Neal

    Managing Director for Financial Services @ Anthropic

  • Harsh Patel

    Applied AI @ Anthropic

  • Morgan Lunt

    Claude Code @ Anthropic

What you’ll learn

  • Why modernization programs fail, and what changes when agents do the work

  • How the code modernization plugin works, and how to install and run it on your own codebase

  • Lessons from real-world modernization programs, including in regulated industries
