On demand

Transforming the world's largest sovereign wealth fund with Agentic AI: NBIM’s journey with Anthropic and AWS

Discover how Norges Bank Investment Management (NBIM), manager of the world's largest sovereign wealth fund (valued at ~$1.8 trillion), is pioneering the use of Agentic AI to transform its operations. In this exclusive webinar, NBIM shares its firsthand experience of deploying AI and measuring its impact, alongside technical insights from Anthropic and AWS. Learn directly from NBIM's journey, explore the market trends shaping the future of AI in financial services, and see live demonstrations of the technologies driving this transformation.

Featured speakers

  • Stian Kirkeberg

    Head of ML and AI at NBIM

  • Regina Jarstein

    Head of Service Provider Management at NBIM

  • Ruben Falk

    Head of Generative AI and ML (Capital Markets) at AWS

  • Jonathan Pelosi

    Head of Financial Services & Insurance at Anthropic

  • Tanveer Mittal

    Applied AI at Anthropic

What you’ll learn

  • A real-world customer story featuring NBIM, which manages the world's largest sovereign wealth fund, valued at ~$1.8 trillion

  • What Anthropic and AWS are seeing in the financial services industry (FSI), including the urgency around AI and the business impact of financial services use cases

  • Practical implementation frameworks and resources
