On demand

Opus 5.5 for Work

Claude Opus 5.5 is now available, and it’s our most capable Opus model for everyday work. It communicates more naturally than Opus 5 and costs about 40% less on typical workloads billed by token, including usage credits.

Join Anthropic’s team for a look at what’s changed and how to use Opus 5.5 in your work. We’ll show you practical use cases you can start with today and walk through the model’s improvements in writing, analysis, and collaboration. We’ll leave time for Q&A at the end.

Featured speakers

  • Amelia Pedone

    Customer Success @ Anthropic

  • Nathan Wu

    Applied AI @ Anthropic

  • Nicholas Lin

    Head of Product for Financial Services @ Anthropic

What you’ll learn

  • Improvements of Opus 5.5 over Opus 5.0, and how you can use it as your daily driver

  • How you can set ambitious goals with Claude

  • How you can work through a real project with Opus 5.5, from analyzing data to writing a doc with a teammate to presenting it as slides
