On demand

Long-Running Agents: How Outtake built a cyber investigator on Claude

AI is making it cheaper and faster for bad actors to operate online. In response, Outtake built a fleet of cyber agents that identify and dismantle threat networks spanning fake executive profiles, cloned websites, and fraudulent apps. In this webinar, the Outtake team walks through its Recon Agent, built on Claude, which traces a single threat indicator to the full adversarial network behind it in minutes. Join us for a live demo and practical takeaways, whether you are a builder creating long-running agents or a defender reimagining security workflows.
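
One way to picture tracing a single indicator to a wider network is as a budgeted breadth-first search over related indicators. The following is a minimal sketch under that assumption, not Outtake's implementation: `trace_network`, `pivot`, `max_lookups`, and the sample indicators are all hypothetical, and a fixed lookup table stands in for the investigation an agent would do at each step.

```python
from collections import deque
from typing import Callable, Iterable


def trace_network(
    seed: str,
    pivot: Callable[[str], Iterable[str]],
    max_lookups: int = 100,
):
    """Hypothetical sketch: expand outward from one indicator, breadth-first.

    Returns (indicators seen, links found, indicators not yet investigated).
    """
    seen = {seed}
    frontier = deque([seed])
    links = []
    lookups = 0
    # The lookup budget (an assumption) keeps a long investigation bounded.
    while frontier and lookups < max_lookups:
        current = frontier.popleft()
        lookups += 1
        for related in pivot(current):
            links.append((current, related))
            # Queue each indicator only once so cycles cannot loop forever.
            if related not in seen:
                seen.add(related)
                frontier.append(related)
    return seen, links, list(frontier)


# Hypothetical sample data standing in for real lookups.
SAMPLE = {
    "domain:login-clone.example": ["ip:192.0.2.10", "email:reg@mail.example"],
    "ip:192.0.2.10": ["domain:login-clone.example", "domain:app-download.example"],
    "email:reg@mail.example": ["profile:fake-exec"],
}

seen, links, pending = trace_network(
    "domain:login-clone.example", lambda indicator: SAMPLE.get(indicator, [])
)
print(sorted(seen))
```

Returning the uninvestigated indicators alongside the results shows whether the budget ran out before the search finished, which gives a longer-running process a record of where it stopped.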

Featured speakers

  • Alex Dhillon

    CEO and Founder @ Outtake

  • Jacob Richards

    GTM Team @ Anthropic

  • Justin Young

    Applied AI @ Anthropic

  • Jack Hayford

    Experimental Engineer @ Outtake

What you’ll learn

  • How Outtake uses Claude to autonomously investigate and map threat infrastructure at scale

  • Practical patterns for building long-running agents that handle complex, multi-step workflows

  • Lessons learned from shipping agentic security workflows in production
