On demand

Production-Grade Agents on Claude Sonnet 5: Live with Zed and ClickHouse

Join Neel from Zed and Ryadh from ClickHouse, alongside Musa, a member of Anthropic's Technical Staff, for an inside look at how both teams run real agentic workloads on Claude Sonnet 5 in production and at scale.

Sonnet 5 brings top-tier intelligence to long-running, high-volume agent work, with a price-to-performance ratio that lets you run it across an entire product rather than reserve it for the hardest calls. In this session, both teams share how they put the model to work: what Sonnet 5 unlocked, which design decisions mattered, and where it changed what they could ship. Expect live demos in their own products, honest reflections on what worked and what didn't, and takeaways you can apply immediately.

Whether you're choosing between models or already building agents at scale, this session shows what frontier capability looks like when it's fast and efficient enough to put everywhere.

Featured speakers

  • Musa Mohannad

    Applied AI @ Anthropic

  • Ryadh Dahimene

    AI/ML Product @ ClickHouse

  • Neel Chotai

    Backend Engineer @ Zed

What you’ll learn

  • Two live product demos: See how Zed and ClickHouse run Sonnet 5 on real workflows inside their products, and the results they're getting

  • Intelligence that scales: Hear how each team uses Sonnet 5 for sustained, high-volume agent work, and the design decisions that made it hold up in production

  • Q&A with practitioners: Put your questions to two builders and an Anthropic team member who work with Sonnet 5 every day
