On demand

Building for production-ready use cases: How Lovable scales with Claude

Join Anthropic and Lovable for an exclusive technical deep dive into why leading engineering teams are choosing Claude for production environments.

Lovable, a leading app development platform, will share its real-world journey of implementing Claude in production for its users, including measurable improvements in development velocity and code quality.

Through live coding demonstrations and detailed insights into customer usage and adoption, you’ll see concrete performance benchmarks and learn actionable strategies for implementing Claude in your own development workflows.

Featured speakers

  • Anisha Bhalla

    GTM, Anthropic

  • Alexandre Pesant

    AI Lead, Lovable

  • Prithvi Rajasekaran

    Applied AI, Anthropic

What you’ll learn

  • How Claude Opus 4.1 and Sonnet’s new 1M-token context window provide unmatched performance for production coding tasks

  • How Lovable evaluates and implements LLMs in production to support diverse user personas

  • Which performance metrics Lovable measures, and how it develops with Claude to ship the best outcomes for its customers in velocity and code quality

  • Practical strategies for implementing Claude in your development workflow
