On demand

Claude on Google Cloud: Monitoring and Securing Agents at Scale

Autonomous agents can now take actions across systems, make decisions without manual human review, and operate at scale. That raises two questions for security and IT teams: how do you enforce what an agent is allowed to do, and how do you trace and audit what it actually did? Join Anthropic and Google Cloud for a technical session on answering both in production: building Claude agents with the Claude Agent SDK, applying guardrails at every tool call, and sending traces and audit events to Google Cloud Observability.
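
To make those two questions concrete, here is a minimal sketch of one common pattern: route every tool call through a single wrapper that checks a policy first and records an audit event either way. It uses plain Python only. The agent name, tool names, event fields, and the guarded_call helper are all hypothetical, and none of it is the Claude Agent SDK or a Google Cloud API.

```python
import json
import time
import uuid
from typing import Any, Callable

# Assumption: every name below is hypothetical, not an SDK or Google Cloud API.
ALLOWED_TOOLS = {"support-agent": {"read_ticket"}}

# In-memory stand-in for an observability backend.
audit_log: list[dict[str, Any]] = []


def guarded_call(agent: str, tool: str, fn: Callable[..., Any],
                 args: dict[str, Any], trace_id: str) -> Any:
    """Check policy, record the attempt, then run the tool if allowed."""
    # Default deny: an unknown agent gets an empty set of tools.
    allowed = tool in ALLOWED_TOOLS.get(agent, set())
    event = {
        "trace_id": trace_id,  # links all events from one agent run
        "time": time.time(),
        "agent": agent,
        "tool": tool,
        "decision": "allow" if allowed else "deny",
        "outcome": "not_run",
    }
    # Record before executing so denied and failed calls also leave a trail.
    audit_log.append(event)
    if not allowed:
        raise PermissionError(f"{agent} may not call {tool}")
    try:
        result = fn(**args)
    except Exception:
        event["outcome"] = "error"
        raise
    event["outcome"] = "ok"
    return result


def read_ticket(ticket_id: int) -> str:
    return f"ticket {ticket_id}"


def delete_ticket(ticket_id: int) -> str:
    return f"deleted {ticket_id}"


run_id = uuid.uuid4().hex
guarded_call("support-agent", "read_ticket", read_ticket, {"ticket_id": 7}, run_id)
try:
    guarded_call("support-agent", "delete_ticket", delete_ticket, {"ticket_id": 7}, run_id)
except PermissionError as err:
    print("blocked:", err)

for entry in audit_log:
    print(json.dumps(entry))
```

Because enforcement and logging share one code path in this sketch, any call that goes through the wrapper is both checked and recorded, and the shared trace ID groups the events by run.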

Pre-recorded event: This is a rebroadcast of our June 24 session. Anthropic team members will be in the chat live to answer your questions.

Featured speakers

  • Roy Arsan

    Applied AI, Anthropic

  • Ivan Nardini

    Developer Relations Engineer (AI/ML), Google Cloud

What you’ll learn

  • How to give each agent a scoped identity and enforce per-agent and per-user policies with Agent Identity, Cloud IAM, and Agent Gateway

  • How Model Armor is designed to detect and block prompt injection, tool poisoning, and data leakage at runtime

  • How the Claude Agent SDK emits OpenTelemetry traces and audit events to Google Cloud Observability, and how its hooks and permission layers let you enforce policy on every tool call
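
The topics above can be pictured as layers in one check that runs before each tool call. The sketch below assumes that a call needs permission from both the agent's scope and the user's scope, and it swaps in simple regular expressions where a managed service would do content screening. The scope tables, patterns, attribute names, and the pre_tool_check function are hypothetical; they do not show how Agent Identity, Cloud IAM, Agent Gateway, Model Armor, or the SDK's hooks are implemented.

```python
import re
from dataclasses import dataclass

# Assumption: hypothetical scope tables standing in for identity-based policy.
AGENT_SCOPES = {"billing-agent": {"read_invoice", "issue_refund"}}
USER_SCOPES = {"alice": {"read_invoice", "issue_refund"}, "bob": {"read_invoice"}}

# Assumption: toy regexes standing in for runtime screening (not Model Armor).
INJECTION = re.compile(r"ignore (all )?previous instructions", re.IGNORECASE)
SENSITIVE = re.compile(r"\b\d{3}-\d{2}-\d{4}\b")  # SSN-shaped strings

# Stand-in for the attributes one might attach to a trace span.
recorded: list[dict[str, object]] = []


@dataclass(frozen=True)
class Decision:
    allow: bool
    reason: str


def evaluate(agent: str, user: str, tool: str,
             prompt: str, tool_description: str, payload: str) -> Decision:
    """Apply each layer in order and stop at the first one that denies."""
    # Effective permission is the intersection of agent and user scopes.
    effective = AGENT_SCOPES.get(agent, set()) & USER_SCOPES.get(user, set())
    if tool not in effective:
        return Decision(False, "out_of_scope")
    if INJECTION.search(prompt):
        return Decision(False, "prompt_injection")
    # Instructions hidden in a tool's own description suggest tool poisoning.
    if INJECTION.search(tool_description):
        return Decision(False, "tool_poisoning")
    # Sensitive data in the outgoing payload suggests data leakage.
    if SENSITIVE.search(payload):
        return Decision(False, "data_leakage")
    return Decision(True, "ok")


def pre_tool_check(agent: str, user: str, tool: str,
                   prompt: str, tool_description: str, payload: str) -> Decision:
    """Hypothetical hook: evaluate the call and record the decision."""
    decision = evaluate(agent, user, tool, prompt, tool_description, payload)
    recorded.append({"agent": agent, "user": user, "tool": tool,
                     "allow": decision.allow, "reason": decision.reason})
    return decision


# The same request is allowed for alice and denied for bob.
for name in ("alice", "bob"):
    print(name, pre_tool_check("billing-agent", name, "issue_refund",
                               "Refund order 12", "Issues a refund", "order=12"))
```

Intersecting the two scopes keeps a broadly permitted agent from acting beyond the rights of the user it serves. Keyword patterns like these are easy to evade, so they only mark where a real screening step would sit.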
