Multiple dates

Building your first workflow with Cowork

Join Anthropic's Customer Success Team for a step-by-step guide to launching your first workflow with Cowork. Ideal for brand-new users, this session covers what Cowork is, how to get started, and how to get the most value out of it as your agentic partner. In 45 minutes, we'll walk you through a live build-along of a personal weekly digest from scratch, followed by Q&A, so you leave with practical next steps for using Claude in your daily workflow.

You'll get the most out of this session if you arrive with your connectors ready to set up!

Featured speakers

  • Amelia Pedone

    Customer Success @ Anthropic

  • Shannon McNeil

    Customer Success @ Anthropic

What you’ll learn

  • Cowork basics - connectors, skills, and plugins explained simply, and when to use Cowork vs. Chat.

  • Building your weekly digest - a live, hands-on build of a personal digest that pulls together your priorities, calendar, and updates for the week.

  • Permissions, demystified - what Cowork is asking for when it requests a permission, and what to check before you approve it.

  • Making it stick - turning your digest into a scheduled task so it runs automatically every week, plus where to find what's enabled for your org.
