Multiple dates

Virtual Claude Code Workshop

Multiple sessions are available. Choose your preferred date and time on the form.

This Claude Code workshop, presented with Tenex, is a 1.5-hour product experience for engineers who ship in codebases they did not write: platform, product, and infrastructure engineers, and the teams that own what runs in production. The focus is the product, the people who build it, and the work you do every sprint.

What you’ll learn

  • See Claude Code on a real codebase, not a to-do app. A fintech merchant console you have never seen, a real ticket, and a change planned before a line gets written, all shown as one continuous workday rather than a feature tour.

  • Take a ticket to a pull request in 90 minutes. Hands-on from the first minute: clone the repo, trace the code, build the feature, and open the PR. Anthropic and Tenex engineers will be on the call to unblock you.

  • Leave with tooling, not a pile of notes. You walk out with a CLAUDE.md and a skill you wrote yourself, checked into git and ready to drop into your own repo Monday morning.
