Multiple dates

Virtual Claude Workshop

Multiple sessions available. Choose your preferred date and time on the form.

This Claude Workshop, presented with Tenex, is a 1.5-hour product experience for business leaders in Finance, Operations, Marketing, HR, Legal, and Sales who live in documents, spreadsheets, decks, and cross-tool workflows. The focus is the product, the people who build it, and the work you do every week.

What you’ll learn

  • See Claude handle a real workday, not a demo sandbox. A live "Day in the Life" follows a business leader through one continuous morning: the brief pulled from Slack and Salesforce, the variance analysis the CFO needed by noon, the board deck that built itself, and the internal tool Engineering said they couldn't get to this quarter.

  • Build something real for your role in 45 minutes. Work hands-on from the first minute with Claude, Claude for Excel and PowerPoint, and connectors across Google Workspace, Salesforce, Slack, and Jira. The Anthropic and Tenex teams are on the call to unblock you.

  • Leave with a plan, not a pile of notes. You finish the session with a personalized "Your First Week with Claude" guide already saved and ready to open Monday morning.
