On demand

Scaling AI Agent Development at Netflix: Production Insights with Claude Sonnet 4.5

Join Netflix engineering leaders and Anthropic's Applied AI team for an exclusive deep dive into how Netflix scales AI-powered productivity across 3,000+ developers. Learn how Netflix's internal AI strategy delivers high-quality context through centralized infrastructure, configuration management, and rigorous evaluation frameworks. This technical session goes beyond theory to show how one of the world's most sophisticated engineering organizations uses Claude Sonnet 4.5, covering real implementations, architectural decisions, and demonstrated productivity improvements.

Featured speakers

  • Matt Bleifer - Product Manager @ Anthropic

  • Gagan Bhat - Applied AI @ Anthropic

  • Eric Wendelin - Engineering Leader @ Netflix

  • Adam Berry - Staff Engineer @ Netflix

  • Zee Waheed - AI Platform Team @ Netflix

What you’ll learn

  • Netflix's AI infrastructure strategy - How Netflix prioritizes and scales internal AI capabilities across a 3,000+ developer organization

  • Evaluation frameworks that work - How Netflix measures model performance and developer productivity, and drives continuous improvement

  • Claude Sonnet 4.5 capabilities - How the model's latest features improve reliability and performance

  • Developer experience transformation - How AI tooling for developers moves beyond operational assistant bots
