On demand

Scaling Claude with Cost Controls

Join Anthropic for a practical session on Claude Enterprise cost controls. In 45 minutes, we'll show how to make consumption-pricing spend predictable with a lightweight setup that one admin can turn on the same day: model defaults, per-teammate spend visibility, natural-language cost answers from Analytics Chat, and usage and cost reporting through the Analytics API. We'll demo key settings throughout and discuss how best to approach deploying Claude across your organization.

Featured speakers

  • Mark Dominguez

    Customer Success @ Anthropic

What you’ll learn

  • Set up in 15 minutes: model defaults and entitlements, per-teammate spend visibility, and plain-English cost answers from Analytics Chat.

  • Spend without surprises: the three commitments that keep consumption pricing predictable with one admin and no FinOps function.

  • Catch the newest features: what just shipped for cost management and what's coming next, straight from the product team.
