On demand

Scaling development with remote agents: Best practices and deep dive with Augment Code

Join Augment Code and Anthropic for an exclusive technical deep dive into how remote agents are transforming software development. Learn how to move from individual contributor to supervisor of an AI engineering team, managing dozens of agents running in the cloud. This workshop goes beyond theory to show the actual implementation, prompts, and infrastructure behind end-to-end task completion. Discover how Claude 4 makes agents more reliable, and see live demonstrations of a new developer experience in which you supervise agents rather than write the code yourself.

Featured speakers

  • Cal Rueb

    Member of Technical Staff at Anthropic

  • Lior Neumann

    Member of Technical Staff at Augment Code

What you’ll learn

  • Mastering the supervisor experience - best practices for managing 10+ AI agents simultaneously

  • Technical architecture insights - a behind-the-scenes look at the infrastructure and technical challenges of building remote agents at scale

  • Practical implementation guidance - actual prompts, techniques, and workflows that work in production environments, not toy examples

  • Economic unlock strategies - how to run agents in parallel, and the business impact of adopting remote agents
