Dec 22, 2026 — 10:00 – 11:00 AM PT

Scheduled tasks: hand Claude the work you repeat every week

Join Anthropic and our partner Andela for a 60-minute live session on having Claude run your recurring work on a schedule. When weekly updates and urgent emails depend on someone remembering them, updates get skipped and emails get missed. You’ll see how scheduled tasks handle that work while you’re away, watch tasks being built live, and leave knowing how to write your first one. Live Q&A follows.

Featured speakers

  • Cory Hymel

    Head of Research, Andela

  • Ethan Abrams

    Customer Success, Anthropic

What you’ll learn

  • How scheduled tasks work. What happens each time a task runs, and why everything the task needs belongs in your instructions.

  • What’s worth scheduling. Four quick questions that tell you which work to hand off and which to keep in a chat.

  • How to write a task that runs well without you. Five habits, including asking for drafts, reporting even on quiet days, and keeping track of what’s already done.

  • What it looks like on real work. Live demos of a weekly digest, an inbox watch that flags urgent requests, and a morning brief that learns from your replies. All demo data is fictional.

  • What to take home. Ready-made prompts and a one-week challenge to schedule your first task.
