On demand

Secure the Advantage: A CISO’s Guide to Agentic AI

CISOs are being asked to approve agentic AI use cases that didn't exist six months ago, often without a governance playbook, a risk model, or a peer benchmark to work from.

Jason Clinton, Deputy CISO at Anthropic, will break down how he evaluates the capability-versus-risk tradeoff at the center of every one of these decisions: which agentic capabilities are ready for enterprise deployment, which ones aren't, and what controls actually matter when the system you're governing can take actions on its own.

He'll use Claude Cowork as one example of how governance primitives (scoped access, network egress controls, SIEM-routed telemetry, admin-paced rollout) can ship alongside the capabilities themselves. But the session goes beyond any single product: it offers a working framework for how security leaders should think about agent governance right now, with live Q&A throughout.
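
To make those four primitives concrete, here is a minimal sketch of how they might combine into one check that runs before an agent acts. It is not Claude Cowork's API or material from the session: the AgentPolicy class, its fields, the group, scope, and host names, and the in-memory list standing in for a SIEM feed are all hypothetical.

```python
import json
from dataclasses import dataclass, field
from typing import Optional
from urllib.parse import urlsplit


@dataclass
class AgentPolicy:
    """Hypothetical policy object for illustration, not a real product API."""

    enabled_groups: set   # admin-paced rollout: groups switched on so far
    scopes: set           # scoped access: permissions granted to the agent
    egress_hosts: set     # egress control: exact hostnames the agent may reach
    siem_queue: list = field(default_factory=list)  # assumed stand-in for a SIEM feed

    def authorize(self, group: str, scope: str, url: Optional[str] = None) -> bool:
        host = urlsplit(url).hostname if url is not None else None
        # Default deny: the action passes only if every check succeeds.
        if group not in self.enabled_groups:
            reason = "group_not_enabled"
        elif scope not in self.scopes:
            reason = "scope_not_granted"
        elif url is not None and host not in self.egress_hosts:
            reason = "egress_blocked"
        else:
            reason = "allowed"
        # Record allows and denials alike. Log only the host, since full
        # URLs can carry sensitive data in their paths or query strings.
        event = {"group": group, "scope": scope, "host": host, "decision": reason}
        self.siem_queue.append(json.dumps(event))
        return reason == "allowed"


# Hypothetical pilot: one group, one read scope, one approved host.
policy = AgentPolicy(
    enabled_groups={"security-pilot"},
    scopes={"tickets:read"},
    egress_hosts={"tickets.example.com"},
)
internal_ok = policy.authorize("security-pilot", "tickets:read", "https://tickets.example.com/42")
external_ok = policy.authorize("security-pilot", "tickets:read", "https://paste.example.net/new")
```

In a real deployment, checks like these would likely be enforced outside the agent's own process (for example, at a network proxy and an identity provider) so that the agent cannot bypass them.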

Featured speakers

  • Jason Clinton

    Deputy CISO @ Anthropic

What you’ll learn

  • A mental model for evaluating agentic use cases. How to break down a request into specific actions, scopes, and blast radii you can actually reason about, rather than treating it as a binary "AI yes or no" decision.

  • The governance primitives that matter. Scoped permissions, egress control, telemetry routing, admin-paced rollout: what good looks like in practice, and the questions to ask your vendors.

  • Where your peers are landing. What CISOs already deploying agentic AI at enterprise scale are prioritizing, and the patterns that separate thoughtful rollouts from the ones generating incidents.
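
As a rough illustration of the first takeaway, the sketch here breaks one request into separate actions, each with its own scope and blast radius, and reviews them one at a time. It is not the speaker's framework: the radius levels, the review rules, and the sample support-agent actions are all hypothetical assumptions.

```python
from dataclasses import dataclass
from enum import IntEnum


class BlastRadius(IntEnum):
    """Hypothetical levels for how far a mistake could spread."""

    USER = 1
    TEAM = 2
    ORG = 3
    EXTERNAL = 4


@dataclass(frozen=True)
class Action:
    name: str
    scope: str          # the permission this action needs
    writes: bool        # does it change state?
    reversible: bool    # can the change be undone?
    radius: BlastRadius


def review(action: Action) -> str:
    """Assumed thresholds for illustration; each organization would set its own."""
    # Read-only actions confined to a user or team carry the least risk.
    if not action.writes and action.radius <= BlastRadius.TEAM:
        return "approve"
    # Irreversible writes that reach the whole org or beyond are held back.
    if action.writes and not action.reversible and action.radius >= BlastRadius.ORG:
        return "defer"
    # Everything in between goes ahead with added controls.
    return "approve with controls"


# Hypothetical request: "let an agent handle support tickets."
request = [
    Action("read_ticket", "tickets:read", False, True, BlastRadius.TEAM),
    Action("draft_reply", "drafts:write", True, True, BlastRadius.USER),
    Action("email_customer", "email:send", True, False, BlastRadius.EXTERNAL),
]
decisions = {action.name: review(action) for action in request}
```

Under these assumed rules, the single request gets three different answers: reading tickets is approved, drafting replies is approved with controls, and emailing customers is deferred.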
