On demand

Securing & Governing Claude: The Compliance API and Security Integrations

Join Anthropic’s Product team to learn about recent launches that help you secure and govern Claude across your organization. In 30 minutes, we’ll show how the Claude Compliance API gives Primary Owners programmatic access to their organization’s usage data (activity events, chats, files, and projects) and how Claude plugs into the security stack your team already runs. The session is built for Enterprise plan admins and security, compliance, and governance teams, and includes a preview of what’s coming and time for Q&A.

Featured speakers

  • Dor Fledel

    Product @ Anthropic

  • Mark Dominguez

    Customer Success @ Anthropic

  • Ally Mueller

    GTM @ Anthropic

What you’ll learn

  • Compliance API essentials: what the API exposes and how Primary Owners turn it on.

  • Fitting Claude into your security stack: how conversation content and activity events flow into the tools your team already runs, across Claude Enterprise and Claude Platform.

  • What’s next for the Compliance API: what we’re building toward to deepen programmatic access to usage data.
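
To make the security-stack idea concrete, here is a minimal sketch of one way activity events might be reshaped before they reach a log or monitoring tool, assuming that tool accepts newline-delimited JSON (NDJSON). It does not call the Compliance API. The input fields (created_at, type, actor) are top-level fields of the Compliance API’s Activity object. The output fields, the helper names, and the sample events are hypothetical, and the sample events include only the fields that the helper reads.

```python
import json
from typing import Iterable


def to_security_record(event: dict) -> dict:
    """Map one activity event to a flat record (hypothetical helper)."""
    actor = event["actor"]
    return {
        "timestamp": event["created_at"],
        "source": "claude",
        "action": event["type"],
        # user_id is present when actor.type is user_actor; otherwise fall back to a placeholder.
        "actor": actor["user_id"] if actor.get("type") == "user_actor" else "unknown",
    }


def to_ndjson(events: Iterable[dict]) -> str:
    """Serialize events as one JSON object per line (hypothetical helper)."""
    return "".join(
        json.dumps(to_security_record(event), sort_keys=True) + "\n"
        for event in events
    )


# Made-up sample events standing in for data retrieved from the API.
sample_events = [
    {
        "created_at": "2025-01-01T09:00:00Z",
        "type": "claude_chat_created",
        "actor": {"type": "user_actor", "user_id": "user_example1"},
    },
    {
        "created_at": "2025-01-01T09:05:00Z",
        "type": "claude_file_uploaded",
        "actor": {"type": "user_actor", "user_id": "user_example2"},
    },
]

print(to_ndjson(sample_events), end="")
```

Keeping the field mapping in one function means a change to the event schema or the destination tool touches a single place.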
