On demand

Ship Code Faster with Claude Code on Vertex AI

Learn how to access and build with Claude Code on Vertex AI to accelerate your development workflows. In this technical webinar, we’ll walk through Claude Code’s capabilities and show how to set it up on Vertex AI. Live demonstrations show Claude Code handling real coding tasks end to end, so you can start building on Vertex AI with confidence. We’ll also answer some of the developer community’s top questions about building with Claude on Vertex AI.

Featured speakers

  • Ivan Nardini

    Developer Relations Engineer (AI/ML) at Google Cloud

  • Roy Arsan

    Applied AI, Anthropic

What you’ll learn

  • Understand Claude Code's core capabilities and how they map to real development workflows

  • Know which Claude Code features are available on Vertex AI, so you can make architecture decisions without guesswork

  • Get up and running with Claude Code on Vertex AI, including how OAuth and API key authentication methods differ, how environment variables behave across sessions, and how to avoid silent auth conflicts

  • Apply best practices for building with Claude Code on Google Cloud
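
To make the idea of a silent auth conflict concrete, here is a minimal pre-flight sketch, not taken from the webinar, that inspects the current session's environment before you launch Claude Code. The variable names (CLAUDE_CODE_USE_VERTEX, CLOUD_ML_REGION, ANTHROPIC_VERTEX_PROJECT_ID, ANTHROPIC_API_KEY) and the use of "1" as the opt-in value are assumptions to verify against the current Claude Code documentation, and check_auth_env is a hypothetical helper. The sketch only flags ambiguous setups; it does not claim which credential Claude Code would actually pick.

```python
import os
from typing import List, Mapping

# Assumption: these variable names are not from the webinar description;
# verify them against the current Claude Code documentation.
VERTEX_FLAG = "CLAUDE_CODE_USE_VERTEX"
VERTEX_SETTINGS = ("CLOUD_ML_REGION", "ANTHROPIC_VERTEX_PROJECT_ID")
API_KEY = "ANTHROPIC_API_KEY"


def check_auth_env(env: Mapping[str, str]) -> List[str]:
    """Hypothetical helper: return warnings about ambiguous auth settings."""
    warnings: List[str] = []
    # Assumption: the value "1" opts in to Vertex AI.
    use_vertex = env.get(VERTEX_FLAG) == "1"

    if use_vertex:
        # Report each Vertex AI setting that is unset or empty.
        for name in VERTEX_SETTINGS:
            if not env.get(name):
                warnings.append(f"{name} is missing")
        # An API key alongside the Vertex flag makes the intent ambiguous.
        if env.get(API_KEY):
            warnings.append(f"{API_KEY} is set alongside {VERTEX_FLAG}")
    elif any(env.get(name) for name in VERTEX_SETTINGS):
        # Vertex AI settings are present, but the opt-in flag is not.
        warnings.append(f"Vertex AI settings found but {VERTEX_FLAG} is not 1")

    return warnings


if __name__ == "__main__":
    # Print variable names only, never their values, so secrets stay hidden.
    for message in check_auth_env(os.environ):
        print(f"warning: {message}")
```

A variable exported in a shell applies only to that session and the processes it starts, so run the check from the same terminal you use to launch Claude Code.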
