On demand

Ship Code Faster with Claude Code on Vertex AI

Learn how to access and build with Claude Code on Vertex AI to accelerate your development workflows. In this technical webinar, we'll walk through Claude Code's capabilities and show how to set it up on Vertex AI. Live demonstrations show Claude Code handling real coding tasks end to end, so you can start building with confidence. We'll also answer some of the developer community's top questions about building with Claude on Vertex AI.

Pre-recorded event: This is a rebroadcast of our April 2 session. Anthropic team members will be in the chat live to answer your questions.

Featured speakers

  • Ivan Nardini

    Developer Relations Engineer (AI/ML), Google Cloud

  • Roy Arsan

    Applied AI, Anthropic

What you'll learn

  • Understand Claude Code's core capabilities and how they map to real development workflows

  • See which Claude Code features are available on Vertex AI, so you can make architecture decisions without guesswork

  • Get up and running with Claude Code on Vertex AI, including how OAuth and API key authentication differ, how environment variables behave across sessions, and how to avoid silent authentication conflicts

  • Apply best practices for building with Claude Code on Google Cloud
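As a preview of the setup topics, here is a minimal sketch of a preflight check for missing settings and competing credentials, plus a way to scope settings to a single launched process. It is not code from the session. The environment variable names are assumptions to verify against the current Claude Code documentation, and the helper functions, project ID, and region are hypothetical.

```python
import os
import subprocess
import sys
from collections.abc import Mapping

# Assumption: settings Claude Code reads to route requests through Vertex AI.
REQUIRED = ("CLAUDE_CODE_USE_VERTEX", "CLOUD_ML_REGION", "ANTHROPIC_VERTEX_PROJECT_ID")
# Assumption: leftover settings that may point at another credential or provider.
COMPETING = ("ANTHROPIC_API_KEY", "ANTHROPIC_AUTH_TOKEN", "CLAUDE_CODE_USE_BEDROCK")


def check_env(env: Mapping[str, str]) -> list[str]:
    """Hypothetical helper: list missing settings and possible conflicts."""
    problems = [f"missing: {name}" for name in REQUIRED if not env.get(name)]
    problems += [f"possible conflict: {name}" for name in COMPETING if env.get(name)]
    return problems


def vertex_env(base: Mapping[str, str], project: str, region: str) -> dict[str, str]:
    """Hypothetical helper: copy base, drop competing settings, add Vertex ones."""
    env = {key: value for key, value in base.items() if key not in COMPETING}
    env["CLAUDE_CODE_USE_VERTEX"] = "1"
    env["CLOUD_ML_REGION"] = region
    env["ANTHROPIC_VERTEX_PROJECT_ID"] = project
    return env


def child_sees(env: Mapping[str, str], name: str) -> str:
    """Start a child process with env and return the value it reads for name."""
    code = "import os, sys; print(os.environ.get(sys.argv[1], ''))"
    result = subprocess.run(
        [sys.executable, "-c", code, name],
        env=dict(env), capture_output=True, text=True, check=True,
    )
    return result.stdout.strip()


if __name__ == "__main__":
    for problem in check_env(os.environ):
        print(problem)
    # Hypothetical project ID and region; substitute your own.
    scoped = vertex_env(os.environ, "my-project", "us-east5")
    # The child inherits the scoped copy; this process's environment is unchanged.
    print("child region:", child_sees(scoped, "CLOUD_ML_REGION"))
```

A process receives a copy of its environment when it starts, so a variable exported in one terminal does not reach another terminal that is already open. The check inspects environment variables only; it does not look at a stored OAuth login or your Google Cloud credentials.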
