On demand

How to ship and scale agents with Claude Managed Agents

Build and ship a working incident-investigator agent on Anthropic's Managed Agents platform: define an Agent, Environment, and Session, stream events, and wire up custom tools, all in six functions. You'll leave with a running agent, the mental model for the server-side loop, and a roadmap to production features.
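
To preview that mental model, here is a minimal in-process sketch of how the three resources, the event stream, and a custom tool might fit together. It is not the Managed Agents API or the workshop's six functions: every class, field, event type, and function name is hypothetical, the log and deploy data are made up, and a scripted routine stands in for the model. It also assumes that a custom tool runs on the client, with the server-side loop pausing until the result comes back.

```python
from collections.abc import Callable, Generator, Iterator
from dataclasses import dataclass, field

# Assumption: every name and event shape here is hypothetical, not the real API.


@dataclass
class Agent:
    """What the agent is: its instructions and the custom tool it may call."""
    system_prompt: str
    deploy_tool: str


@dataclass
class Environment:
    """Where the agent works: here, just an in-memory set of files."""
    files: dict[str, str]


@dataclass
class Session:
    """One run that pairs an Agent with an Environment and records its events."""
    agent: Agent
    environment: Environment
    history: list[dict] = field(default_factory=list)

    def record(self, event: dict) -> dict:
        self.history.append(event)
        return event


def server_loop(session: Session) -> Generator[dict, object, None]:
    """Scripted stand-in for the server-side loop (no model is called)."""
    log = session.environment.files.get("app.log", "")
    errors = [line for line in log.splitlines() if line.startswith("ERROR")]
    yield session.record({"type": "status", "text": f"{len(errors)} error line(s)"})
    if not errors:
        yield session.record({"type": "message", "text": "no incident found"})
        return
    service = errors[0].split()[1]  # made-up log format: LEVEL service detail
    # Pause here until the client sends back the custom tool's result.
    deploy = yield session.record(
        {"type": "tool_call", "name": session.agent.deploy_tool,
         "input": {"service": service}}
    )
    yield session.record(
        {"type": "message", "text": f"{service} failed; last deploy was {deploy}"}
    )


def stream_events(session: Session, tools: dict[str, Callable]) -> Iterator[dict]:
    """Client side: relay each event and answer tool calls locally."""
    stream = server_loop(session)
    reply = None
    while True:
        try:
            event = stream.send(reply)
        except StopIteration:
            return
        yield event
        # Only tool calls need an answer; other events are informational.
        is_call = event["type"] == "tool_call"
        reply = tools[event["name"]](**event["input"]) if is_call else None


def last_deploy(service: str) -> str:
    """Hypothetical custom tool backed by made-up deploy data."""
    return {"checkout": "v2"}.get(service, "unknown")


session = Session(
    Agent("Investigate incidents.", "last_deploy"),
    Environment({"app.log": "INFO checkout started\nERROR checkout timeout"}),
)
for event in stream_events(session, {"last_deploy": last_deploy}):
    print(event)
```

In this sketch the client never decides what happens next. It only consumes events and answers tool calls, while the loop and the history live with the session.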

Following the build, Eric Liu, Product Manager at Notion, will demo how Notion used Managed Agents to build External Agents, pairing Claude’s coding and file-editing strengths with Notion as the place where your teams collaborate.

Prerequisites

This is a hands-on workshop where you'll build an agent live on your own laptop. To prepare for the session, take the following steps:

  • Clone the workshop repository: cwc26.short.gy/workshops
  • Run cd cwc-workshops/ship-your-first-managed-agent to enter this session's directory
  • Have your Anthropic API key ready
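
One way to confirm the setup is a small preflight check, run from the folder where you cloned the repository. This is a sketch, not part of the workshop repository: the preflight function is hypothetical. The workshop's README has you copy .env.example to .env in the session directory and put your ANTHROPIC_API_KEY in .env, so the check looks there.

```python
from pathlib import Path

# Session directory taken from the cd step, relative to where you cloned.
SESSION_DIR = Path("cwc-workshops") / "ship-your-first-managed-agent"
# The workshop README has you put this key in the session directory's .env file.
KEY_VAR = "ANTHROPIC_API_KEY"


def preflight(root: Path) -> list[str]:
    """Hypothetical helper: return a description of each missing prerequisite."""
    problems = []
    if not (root / SESSION_DIR).is_dir():
        problems.append(f"missing directory: {SESSION_DIR.as_posix()}")
    env_file = root / SESSION_DIR / ".env"
    lines = env_file.read_text().splitlines() if env_file.is_file() else []
    # Checks only that a value is set; the key itself is never printed.
    if not any(
        line.startswith(f"{KEY_VAR}=") and line.split("=", 1)[1].strip()
        for line in lines
    ):
        problems.append(f"{KEY_VAR} is not set in .env")
    return problems


if __name__ == "__main__":
    issues = preflight(Path.cwd())
    print("\n".join(issues) if issues else "Ready for the session")
```

The check makes no network call, so it confirms that a key is present, not that the key is valid.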

Featured speakers

  • Isabella He, Applied AI @ Anthropic
  • Eric Liu, Product Manager @ Notion

What you’ll learn

  • How to build and ship a production-grade agent with the three core Managed Agents resources: Agent, Environment, and Session
