On demand

Startup Builds: Getting Started with Loops

Join Mark Nowicki from Anthropic’s Applied AI team for a live session on the four loop patterns in Claude Code and how to choose the right one for the job in front of you. We’ll run through all four to show how each works and when to use it.

You’ll learn how to build a working loop as we put one together live: define what “done” means, set a budget, add a checkpoint, and fix a loop that won’t stop. You’ll leave with loop recipes you can run on your own codebase the next day.
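
As a rough preview of how a done condition, a budget, and a checkpoint can fit together, here is a minimal sketch in plain Python. It is not one of the session’s recipes and does not call Claude Code. The names `run_loop`, `step`, `is_done`, and `max_iters`, the JSON checkpoint file, and the “failing tests” counter are all hypothetical, and the budget is assumed to be an iteration count.

```python
import json
import tempfile
from pathlib import Path
from typing import Callable


# Hypothetical helper: every name here is an assumption for illustration.
def run_loop(
    initial: dict,
    step: Callable[[dict], dict],
    is_done: Callable[[dict], bool],
    max_iters: int,
    checkpoint: Path,
) -> tuple[str, dict]:
    # Resume from the checkpoint if an earlier run left one behind.
    if checkpoint.exists():
        saved = json.loads(checkpoint.read_text())
        state, used = saved["state"], saved["used"]
    else:
        state, used = initial, 0

    while not is_done(state):  # "done" is an explicit, checkable condition
        if used >= max_iters:  # budget: total iterations across all runs
            return "budget_exhausted", state
        state = step(state)
        used += 1
        # Checkpoint after every step so progress survives a restart.
        checkpoint.write_text(json.dumps({"state": state, "used": used}))
    return "done", state


# Stand-in for one unit of agent work (assumption: fixes one test per step).
def fix_one(state: dict) -> dict:
    return {"failing_tests": state["failing_tests"] - 1}


def all_pass(state: dict) -> bool:
    return state["failing_tests"] == 0


with tempfile.TemporaryDirectory() as tmp:
    path = Path(tmp) / "checkpoint.json"
    first = run_loop({"failing_tests": 3}, fix_one, all_pass, 2, path)
    second = run_loop({"failing_tests": 3}, fix_one, all_pass, 5, path)

print(first)   # ('budget_exhausted', {'failing_tests': 1})
print(second)  # ('done', {'failing_tests': 0})
```

The second call raises the budget and resumes from the saved state instead of starting over. Storing the spent budget in the checkpoint keeps a restart from silently resetting it.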

Featured speakers

  • Mark Nowicki

    Applied AI @ Anthropic

What you’ll learn

  • The four loop patterns in Claude Code, and which one to reach for based on the job in front of you

  • How to build a loop that finishes: define done, set a budget, add a checkpoint

  • How to fix a loop that won’t stop, with take-home recipes you can rerun on your own codebase
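
One possible way to stop a loop that never reaches its done condition is a stall check: give up once progress has flatlined for a few iterations. The sketch below is an assumption about how such a guard could look, not the fix taught in the session. The names `run_until_stalled`, `remaining`, `patience`, and `max_iters` are hypothetical, and progress is assumed to be a count of remaining work that should fall to zero.

```python
from typing import Callable


# Hypothetical helper: names and the progress metric are assumptions.
def run_until_stalled(
    step: Callable[[int], int],
    remaining: int,
    patience: int,
    max_iters: int,
) -> tuple[str, int]:
    """Return (reason for stopping, number of steps taken)."""
    best = remaining  # lowest amount of remaining work seen so far
    stalled = 0       # consecutive steps that did not beat `best`
    for i in range(max_iters):
        if remaining == 0:
            return "done", i
        remaining = step(remaining)
        if remaining < best:
            best, stalled = remaining, 0
        else:
            stalled += 1
            if stalled >= patience:
                return "stalled", i + 1
    return ("done" if remaining == 0 else "budget_exhausted"), max_iters


# Stand-in for a stuck loop: it reaches 2, then bounces between 3 and 2.
def oscillate(n: int) -> int:
    return n - 1 if n > 2 else 3


print(run_until_stalled(oscillate, 5, patience=3, max_iters=50))        # ('stalled', 6)
print(run_until_stalled(lambda n: n - 1, 5, patience=3, max_iters=50))  # ('done', 5)
```

Comparing against the best value seen so far, rather than the previous step, catches a loop that keeps undoing and redoing the same work, and it stops well before the full budget is spent.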
