Nov 5, 2026 — 9:00 – 9:30 AM PT

The State of Cybersecurity: What Frontier AI Changes for Security Leaders

A briefing for CISOs and security leaders on what attackers can do with AI now, and how to adjust your security program to keep up.

Attackers now use AI to find and exploit software vulnerabilities, and security teams are under pressure to find and fix those vulnerabilities sooner. That pressure changes how security programs set priorities and measure team performance. In this session, Anthropic speakers walk through what our published threat research shows about attackers’ use of AI, and what security leaders are changing in their programs as a result. You’ll also see how teams use Claude Security to scan their codebases and review suggested patches, so you can start fixing vulnerabilities right away.

Featured speakers

  • Riggs Goodman

    Applied AI, Anthropic

  • Brett Andrews

    Applied AI, Anthropic

What you’ll learn

  • How attackers are using AI today, based on Anthropic’s published threat research

  • How to update your security program for faster attacks, including service-level agreements (SLAs) and incentives that encourage teams to scan for vulnerabilities

  • Practical first steps for managing vulnerabilities with Claude, from scanning code to reviewing suggested patches
