Oct 21, 2026 — 10:00 – 11:00 AM PT

Tokenomics on AWS: Control and optimize your Claude spend

The price per token is only part of what you pay to run Claude on AWS. The rest depends on how you set it up. Your default models, your admin controls, and the way your agents are built all shape the final bill. You control every one of them, and this session shows you how to use them to optimize the cost of Claude on AWS.
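
To see why setup matters as much as the rate, here is a minimal sketch of what one agent task might cost. It assumes a simple loop that resends the full context on every turn, and it ignores prompt caching and tool results. The token counts and the names Price and task_cost are hypothetical placeholders. The prices are Anthropic's published base rates for Claude Opus 5.6 and Claude Haiku 4.5; for Amazon Bedrock rates, see the Amazon Bedrock pricing page.

```python
from dataclasses import dataclass


@dataclass(frozen=True)
class Price:
    """Rate card, in USD per million tokens."""
    input_per_mtok: float
    output_per_mtok: float


def task_cost(price: Price, base_context: int, output_per_turn: int, turns: int) -> float:
    """Estimate the USD cost of one task (hypothetical helper)."""
    # Assumption: each turn resends the base context plus all earlier outputs.
    input_tokens = sum(base_context + t * output_per_turn for t in range(turns))
    output_tokens = turns * output_per_turn
    return (input_tokens * price.input_per_mtok
            + output_tokens * price.output_per_mtok) / 1_000_000


# Published base prices: Claude Opus 5.6 (larger) and Claude Haiku 4.5 (smaller).
larger_model = Price(input_per_mtok=4.0, output_per_mtok=20.0)
smaller_model = Price(input_per_mtok=1.0, output_per_mtok=5.0)

baseline = task_cost(larger_model, base_context=20_000, output_per_turn=1_000, turns=10)
# Same price per token, but a smaller context and fewer turns.
leaner_agent = task_cost(larger_model, base_context=8_000, output_per_turn=1_000, turns=6)
# Same leaner agent, with a cheaper default model.
leaner_and_smaller = task_cost(smaller_model, base_context=8_000, output_per_turn=1_000, turns=6)

print(f"{baseline:.3f} {leaner_agent:.3f} {leaner_and_smaller:.3f}")  # 1.180 0.372 0.093
```

With these made-up token counts, the first drop comes entirely from agent design, since the price per token never changes. The second comes from the choice of default model.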

In this technical session, Anthropic and AWS will walk through two before-and-after cost comparisons. The first covers admin setup, spend controls, and default model settings for Claude Code, Claude Enterprise, and Claude Desktop on Amazon Bedrock. The second shows builders on the Claude API how to measure cost per completed task for an existing agent, then use Claude Code to find savings and measure again.
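
One plausible way to define cost per completed task is total spend across all runs, including failed ones, divided by the number of runs that completed. The sketch here assumes that definition, which may differ from the one used in the session. The names Run and cost_per_completed_task and the run data are hypothetical and are not measured results. The prices are Anthropic's published base rates for Claude Opus 5.6.

```python
from dataclasses import dataclass

# Claude Opus 5.6 base prices in USD per million tokens.
INPUT_PER_MTOK = 4.0
OUTPUT_PER_MTOK = 20.0


@dataclass(frozen=True)
class Run:
    """Hypothetical log record: total token usage and outcome of one agent run."""
    input_tokens: int
    output_tokens: int
    completed: bool


def cost_per_completed_task(runs: list[Run]) -> float:
    """Assumed definition: spend on all runs divided by the completed count."""
    completed = sum(1 for r in runs if r.completed)
    if completed == 0:
        raise ValueError("no completed tasks to divide by")
    # Failed runs still count toward spend.
    spend = sum(r.input_tokens * INPUT_PER_MTOK + r.output_tokens * OUTPUT_PER_MTOK
                for r in runs) / 1_000_000
    return spend / completed


# Made-up runs of the same three tasks, before and after an optimization pass.
before = [Run(200_000, 10_000, True), Run(250_000, 10_000, False), Run(150_000, 10_000, True)]
after = [Run(100_000, 5_000, True), Run(120_000, 6_000, True), Run(80_000, 4_000, True)]

before_cost = cost_per_completed_task(before)
after_cost = cost_per_completed_task(after)
print(f"before ${before_cost:.2f}, after ${after_cost:.2f}")  # before $1.50, after $0.50
```

Dividing by completed tasks rather than by runs keeps the comparison honest: a change that makes each run cheaper but causes more failures can still raise this number.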

What you’ll learn

  • How to optimize the cost of Claude on AWS.

  • How to set up admin and spend controls for Claude Code, Claude Enterprise, and Claude Desktop on Amazon Bedrock.

  • How to choose default models and settings that keep cost in check.

  • How to measure cost per completed task for an agentic application.

  • How to use Claude Code to find and apply savings in your API application, then compare the results.