On demand

Unified Claude: Security and admins Q&A session

We invite admins and security teams to this session with Anthropic’s team for guidance on migrating your org to unified Claude before the separate chat and Cowork experiences are deprecated. You’ll leave knowing why one unified Claude is simpler for your team and easier for you to govern, and exactly how to make the switch.

Featured speakers

  • Amelia Pedone

    Customer Success @ Anthropic

  • Abel Ribbink

    Applied AI, Security @ Anthropic

What you’ll learn

  • How unified Claude simplifies governance for admins

  • Why unified Claude is easier for end users to use for work

  • How to run a security review for the unified Claude experience

  • The rollout timeline, and what you can do now to prepare
