On demand

Unified Claude: What it means for admins

Chat and Cowork are coming together into a single, simpler Claude experience across web, desktop, and mobile: one place for everything from asking a quick question to producing a deliverable with a full analysis.

Admins and security teams: join Anthropic’s team for a look at what’s changing for your organization, and when. You’ll leave knowing why one unified Claude is simpler for your team and easier for you to govern, and exactly how to make the switch. We’ll save time for Q&A at the end.

Featured speakers

  • Dor Fledel

    Product @ Anthropic

  • Mayank Malhotra

    Product @ Anthropic

  • Amelia Pedone

    Customer Success @ Anthropic

What you’ll learn

  • How unified Claude simplifies governance for admins

  • Why unified Claude is easier for end users to use for work

  • How to run a security review for the unified Claude experience

  • The rollout timeline, and what you can do now to prepare
