On demand

Voice and Intelligence: Building the Human Interface for Customer Experience

Scripted phone systems handle only what the script anticipated. Most callers want something it didn't. Voice agents that reason can handle those requests anyway.

Join Nikhil Gupta, CTO and Co-Founder of Vapi, and Marius Buleandra of the Applied AI Team at Anthropic for a conversation on what happens when real-time voice meets frontier intelligence, and on the new opportunities that combination opens for every customer conversation. The session draws on the platform behind 1 billion+ calls and 1M+ developers.

Featured speakers

  • Marius Buleandra

    Applied AI Team @ Anthropic and Former YC Founder

  • Nikhil Gupta

    Co-Founder & CTO @ Vapi

What you’ll learn

  • Why voice is the highest-intent channel, and why customer satisfaction (CSAT) scores haven't moved in a decade

  • How real-time voice infrastructure and frontier LLMs like Claude combine into a genuinely human interface

  • The use cases Vapi and Claude are uniquely suited for, from inbound support to outbound qualification and complex multi-step tasks

  • Where voice AI goes next, and how to position your team for it
