On demand

What We Shipped: Feature Updates, Tips, and Live Q&A with the Claude Code Team

Join the Claude Code team for a monthly look at what we’ve shipped and how to get the most out of it. We’ll walk through the latest features, share tips from our own workflows, and answer your questions live.

Featured speakers

  • Adam Wolff

    Claude Code @ Anthropic

  • Thariq Shihipar

    Claude Code @ Anthropic

  • Kacie Jenkins

    Claude Code Marketing @ Anthropic

What you’ll learn

  • What shipped recently: a walkthrough of new Claude Code features and improvements, with context on why we built them and how to adopt them

  • Practical tips and tutorials straight from the team: the workflows we actually use day to day

  • Live Q&A: bring your questions and get answers directly from the people building the product
